A Multi-index RAG pipeline

Lesson 40, 8 min

Once semantic search (vector embeddings) and lexical search (BM25) each work on their own, the next step is to combine them into a single search pipeline. This hybrid approach pairs matching on meaning with matching on exact terms, which delivers more accurate results than either method alone.

[Figure: The user question about INC-2023-Q4-011 runs through semantic and lexical search in parallel, then their results merge.]

Creating a Unified Interface

The two search implementations expose nearly identical APIs: each has an add_document() method and a search() method that are called the same way. This consistency makes it straightforward to wrap them in a single Retriever class.

[Figure: VectorIndex and BM25Index each have add_document, which adds a text chunk, and search, which returns chunks and scores.]
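One way to make that shared API explicit is a typing Protocol. This is a minimal sketch: the names SearchIndex and WordOverlapIndex are hypothetical, and it assumes a chunk is a dict with a "content" key and that search() returns (chunk, score) pairs, best match first.

```python
from typing import Any, Protocol, runtime_checkable

# Assumption: a chunk is a dict with a "content" key.
Document = dict[str, Any]


@runtime_checkable
class SearchIndex(Protocol):
    """Hypothetical name for the interface both indexes share."""

    def add_document(self, document: Document) -> None: ...

    def search(self, query_text: str, k: int = 1) -> list[tuple[Document, float]]: ...


class WordOverlapIndex:
    """Hypothetical toy index that scores chunks by shared words."""

    def __init__(self) -> None:
        self._docs: list[Document] = []

    def add_document(self, document: Document) -> None:
        self._docs.append(document)

    def search(self, query_text: str, k: int = 1) -> list[tuple[Document, float]]:
        terms = set(query_text.lower().split())
        # Score = number of distinct query words that appear in the chunk.
        scored = [
            (doc, float(len(terms & set(doc["content"].lower().split()))))
            for doc in self._docs
        ]
        scored.sort(key=lambda pair: pair[1], reverse=True)  # Best match first.
        return scored[:k]


index = WordOverlapIndex()
index.add_document({"content": "Cybersecurity incident report"})
index.add_document({"content": "Quarterly financial analysis"})
print(isinstance(index, SearchIndex))  # True
print(index.search("incident report")[0][0]["content"])  # Cybersecurity incident report
```

Because a Protocol is structural, an index needs no common base class; it only has to provide the two methods. Note that the isinstance check confirms the methods exist, not that their signatures match.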

The Retriever acts as a coordinator that forwards user queries to both indexes, collects their results, and merges them into a single ranked list.

[Figure: Diagram of the Retriever: a user question goes to both the VectorIndex and the BM25Index, whose results are merged.]

Reciprocal Rank Fusion

The challenge is merging results from different search methods that use different scoring systems. Vector search returns cosine similarity scores, while BM25 returns relevance scores - you can't simply combine these numbers directly.
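A small sketch shows what can go wrong when raw scores are summed. The chunk names and scores below are made up for illustration, and they assume higher is better for both methods.

```python
# Hypothetical scores: cosine similarity is at most 1, BM25 has no such cap.
cosine = {"A": 0.91, "B": 0.55, "C": 0.40}
bm25 = {"A": 2.1, "B": 1.9, "C": 7.8}


def order(scores):
    """Return chunk names sorted from highest to lowest score."""
    return sorted(scores, key=scores.get, reverse=True)


# Naive merge: add the two raw scores for each chunk.
naive = {chunk: cosine[chunk] + bm25[chunk] for chunk in cosine}

print(order(cosine))  # ['A', 'B', 'C']
print(order(bm25))    # ['C', 'A', 'B']
print(order(naive))   # ['C', 'A', 'B']
```

Here the larger BM25 values swamp the cosine values, so the "merged" order simply repeats the BM25 order.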

Instead, we use a technique called Reciprocal Rank Fusion (RRF). This method focuses on the rank position of results rather than their raw scores.

[Figure: VectorIndex and BM25Index result tables for the example below, each with a score column, such as 0.234 and 0.184 at rank 1.]

Here's how it works with an example. Say your vector search returns sections 2, 7, and 6 in that order, while BM25 returns sections 6, 2, and 7. To merge these:

[Figure: The ranked results from VectorIndex and BM25Index combined into one table of each text chunk's rank from both indexes.]

First, create a table showing each text chunk and its rank from both search methods:

  • Section 2: Rank 1 from vector, rank 2 from BM25
  • Section 7: Rank 2 from vector, rank 3 from BM25
  • Section 6: Rank 3 from vector, rank 1 from BM25
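This table can be built from the two ordered result lists. The sketch below uses a hypothetical helper, build_rank_table, and assumes a chunk missing from one list gets None in that column.

```python
def build_rank_table(result_lists):
    """Hypothetical helper: map each chunk to its 1-based rank in every list."""
    table = {}
    for column, results in enumerate(result_lists):
        for rank, chunk in enumerate(results, start=1):
            # Assumption: None marks a chunk that a given index did not return.
            ranks = table.setdefault(chunk, [None] * len(result_lists))
            ranks[column] = rank
    return table


vector_results = ["Section 2", "Section 7", "Section 6"]
bm25_results = ["Section 6", "Section 2", "Section 7"]

table = build_rank_table([vector_results, bm25_results])
print(table)  # {'Section 2': [1, 2], 'Section 7': [2, 3], 'Section 6': [3, 1]}
```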

[Figure: Table of each section's ranks from vector and BM25 with its RRF score, noting a higher score means a more relevant chunk.]

Then apply the RRF formula to calculate a combined score for each chunk:

RRF_score(d) = Σ(1 / (k + rank_i(d)))

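Here k is a constant (typically 60, but we'll use 1 for clearer results) and rank_i(d) is the rank of document d in the results of the i-th index. The sum runs over every index that returned d; an index that did not return d adds nothing to its score.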
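The choice of k can change which chunk wins. This is a minimal sketch of the formula, using a hypothetical rrf_score function and made-up ranks: one chunk ranks first in one index but tenth in the other, while the other chunk ranks fourth in both.

```python
def rrf_score(ranks, k=60):
    """Hypothetical helper: sum 1 / (k + rank) over a chunk's ranks."""
    return sum(1.0 / (k + rank) for rank in ranks)


# Made-up ranks for illustration.
spiky = [1, 10]   # First in one index, tenth in the other.
steady = [4, 4]   # Fourth in both indexes.

for k in (1, 60):
    winner = "spiky" if rrf_score(spiky, k) > rrf_score(steady, k) else "steady"
    print(k, winner)
# 1 spiky
# 60 steady
```

A small k rewards a single top placement heavily, while a larger k flattens the gap between ranks and favors chunks that place consistently across indexes.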

[Figure: Reciprocal Rank Fusion formula and a table of three sections' vector and BM25 ranks and scores, where higher is more relevant.]

For our example:

  • Section 2: 1.0/(1+1) + 1.0/(1+2) = 0.833
  • Section 7: 1.0/(1+2) + 1.0/(1+3) = 0.583
  • Section 6: 1.0/(1+3) + 1.0/(1+1) = 0.75

[Figure: Table of each text chunk's rank from vector, rank from BM25, score, and final rank, where a higher score is more relevant.]

The final ranking is Section 2 (0.833), Section 6 (0.75), Section 7 (0.583). This matches intuition: Section 2 placed in the top two in both searches, Section 6 was first in one and last in the other, and Section 7 never ranked first.
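The whole example can be reproduced in a few lines. This is a sketch of RRF over plain ranked lists; the function name reciprocal_rank_fusion is hypothetical.

```python
from collections import defaultdict


def reciprocal_rank_fusion(result_lists, k=60):
    """Hypothetical helper: fuse ranked lists into (chunk, score) pairs, best first."""
    scores = defaultdict(float)
    for results in result_lists:
        for rank, chunk in enumerate(results, start=1):
            scores[chunk] += 1.0 / (k + rank)  # Each list contributes one term.
    return sorted(scores.items(), key=lambda item: item[1], reverse=True)


vector_results = ["Section 2", "Section 7", "Section 6"]
bm25_results = ["Section 6", "Section 2", "Section 7"]

fused = reciprocal_rank_fusion([vector_results, bm25_results], k=1)
for chunk, score in fused:
    print(f"{chunk}: {score:.3f}")
# Section 2: 0.833
# Section 6: 0.750
# Section 7: 0.583
```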

[Figure: The RRF table described above, adding a "Final Rank" column and the note that a higher score means a more relevant text chunk.]

Implementation

The Retriever class implementation is straightforward:

[Figure: Retriever class in a notebook that raises errors for no indexes, non-string query text, non-positive k, and negative k_rrf.]

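```python
class Retriever:
    def __init__(self, *indexes):
        # Each index must provide add_document() and search()
        self._indexes = list(indexes)

    def add_document(self, document):
        # Forward the document so every index holds the same chunks
        for index in self._indexes:
            index.add_document(document)

    def search(self, query_text, k=1, k_rrf=60):
        # k is the number of results to return; k_rrf is the constant k in the RRF formula
        # Get results from all indexes
        all_results = [index.search(query_text, k) for index in self._indexes]

        # Apply reciprocal rank fusion
        # ... merge logic here ...
```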

[Figure: The merge logic left out of the code above: it builds doc_ranks, defines calc_rrf_score, then keeps docs scoring above 0.]

The merge logic tracks document ranks across all search results, calculates RRF scores, and returns the top-k documents sorted by their combined scores.
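One possible complete version is sketched below; it follows the description above but is not the notebook's exact code. It assumes each index returns (document, score) pairs best first, and that a document's "content" value uniquely identifies it. FixedOrderIndex is a hypothetical stub that replays a preset ranking.

```python
class Retriever:
    def __init__(self, *indexes):
        if not indexes:
            raise ValueError("At least one index is required")
        self._indexes = list(indexes)

    def add_document(self, document):
        for index in self._indexes:
            index.add_document(document)

    def search(self, query_text, k=1, k_rrf=60):
        if not isinstance(query_text, str):
            raise TypeError("query_text must be a string")
        if k <= 0:
            raise ValueError("k must be positive")
        if k_rrf < 0:
            raise ValueError("k_rrf must be non-negative")

        # Get results from all indexes.
        all_results = [index.search(query_text, k) for index in self._indexes]

        # Record every rank a document received, keyed by its content (assumed unique).
        docs, doc_ranks = {}, {}
        for results in all_results:
            for rank, (doc, _score) in enumerate(results, start=1):
                key = doc["content"]
                docs.setdefault(key, doc)
                doc_ranks.setdefault(key, []).append(rank)

        def calc_rrf_score(ranks):
            return sum(1.0 / (k_rrf + rank) for rank in ranks)

        # Only returned documents are tracked, so every score here is already above 0.
        scored = [(docs[key], calc_rrf_score(r)) for key, r in doc_ranks.items()]
        scored.sort(key=lambda pair: pair[1], reverse=True)
        return scored[:k]


class FixedOrderIndex:
    """Hypothetical stub that ignores the query and returns a preset order."""

    def __init__(self, order):
        self._order = order
        self._docs = {}

    def add_document(self, document):
        self._docs[document["content"]] = document

    def search(self, query_text, k=1):
        return [(self._docs[name], 0.0) for name in self._order[:k]]


retriever = Retriever(
    FixedOrderIndex(["Section 2", "Section 7", "Section 6"]),  # Stands in for VectorIndex.
    FixedOrderIndex(["Section 6", "Section 2", "Section 7"]),  # Stands in for BM25Index.
)
for name in ("Section 2", "Section 6", "Section 7"):
    retriever.add_document({"content": name})

top = retriever.search("any query", k=3, k_rrf=1)
print([doc["content"] for doc, _ in top])  # ['Section 2', 'Section 6', 'Section 7']
```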

Testing the Hybrid Approach

For the query "what happened with INC-2023-Q4-011?", the hybrid approach delivers much better results than vector search alone. For comparison, vector search on its own returned:

[Figure: Vector search alone, returning Section 10: Cybersecurity Analysis at distance 0.634 and Section 3: Financial Analysis at distance 0.809.]

The hybrid results now correctly prioritize:

  1. Section 10: Cybersecurity Analysis (the actual incident report)
  2. Section 2: Software Engineering (relevant context)
  3. Section 5: Legal Developments (less relevant but still related)

[Figure: Notebook output: Section 10 Cybersecurity Analysis scores about 0.0325, Section 2 about 0.0320, Section 5 about 0.0308.]
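These scores look small and tightly packed, which is expected from the formula. As a rough check, assume the default k_rrf of 60 and two indexes; the per-index ranks used for Section 10 are inferred from its score, not shown in the output.

$$
\text{max score} = \frac{1}{60+1} + \frac{1}{60+1} \approx 0.0328
$$

$$
\text{Section 10} = \frac{1}{60+1} + \frac{1}{60+2} \approx 0.0164 + 0.0161 = 0.0325
$$

So a score of about 0.0325 is consistent with Section 10 ranking first in one index and second in the other. Only the ordering of RRF scores is meaningful, not their absolute size.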

Benefits of the Hybrid Architecture

This design offers several advantages:

  • Modular design: Each search index is implemented independently with the same API
  • Easy extensibility: You can add new search methods by implementing the same search() and add_document() interface
  • Better accuracy: Combines semantic understanding with exact keyword matching
  • Flexible fusion: The RRF algorithm works regardless of how many search indexes you combine

[Figure: Retriever sends the question to VectorIndex, BM25Index, and a third box labeled ???Index, then merges the two result sets.]

Because the API is consistent, you could add a third search index (perhaps one that specializes in named entity recognition or handles specific document types), and the Retriever would fold its results into the final ranking without any code changes.
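As a minimal sketch of such an index, the hypothetical IncidentIdIndex below uses a regular expression rather than true named entity recognition. It assumes incident IDs follow the shape of INC-2023-Q4-011 and that documents are dicts with a "content" key; the sample texts are invented.

```python
import re
from collections import Counter

# Assumption: IDs look like INC-<year>-Q<quarter>-<three digits>.
ID_PATTERN = re.compile(r"\bINC-\d{4}-Q[1-4]-\d{3}\b")


class IncidentIdIndex:
    """Hypothetical third index: ranks chunks by mentions of the queried IDs."""

    def __init__(self):
        self._entries = []

    def add_document(self, document):
        # Count each incident ID once, at indexing time.
        id_counts = Counter(ID_PATTERN.findall(document["content"]))
        self._entries.append((document, id_counts))

    def search(self, query_text, k=1):
        wanted = set(ID_PATTERN.findall(query_text))
        scored = [
            (doc, float(sum(counts[i] for i in wanted)))
            for doc, counts in self._entries
        ]
        # Drop chunks with no matching ID so they earn no RRF credit from this index.
        matches = [pair for pair in scored if pair[1] > 0]
        matches.sort(key=lambda pair: pair[1], reverse=True)
        return matches[:k]


index = IncidentIdIndex()
index.add_document({"content": "See INC-2023-Q4-011 for details."})
index.add_document({"content": "INC-2023-Q4-011 opened. INC-2023-Q4-011 closed."})
index.add_document({"content": "No incidents mentioned here."})

results = index.search("what happened with INC-2023-Q4-011?", k=5)
print([score for _, score in results])  # [2.0, 1.0]
```

Passing an instance as a third argument to Retriever would be enough to include it, since RRF only needs the order of its results.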

Hybrid search gives your RAG pipeline more robust retrieval than either method alone, and it performs well across a wider range of query types, from conceptual questions to exact identifiers.