A typical eval workflow

Lesson 118 min

A typical prompt evaluation workflow follows five steps that let you improve a prompt systematically by measuring its output. There are many ways to assemble such a workflow, and both open source and paid tools are available, but understanding the core process lets you start small and scale up as needed.

[Figure: The five steps of the prompt eval workflow, from drafting a prompt to changing the prompt and repeating, described below.]

Step 1: Draft a Prompt

Start by writing an initial prompt that you want to improve. For this example, we'll use a simple prompt:

python
question = "What's 2+2?"  # Example input; the f-string needs this defined first
prompt = f"""
Please answer the user's question:

{question}
"""

[Figure: The initial prompt draft shown above, with a note that we will not know if it is effective until we evaluate it objectively.]

This basic prompt will serve as our baseline for testing and improvement.
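
An f-string is filled in at the moment it is evaluated, so reusing this prompt across many questions usually means wrapping it in a function. Here is a minimal sketch; the name `build_prompt` is a hypothetical helper chosen for illustration.

```python
# build_prompt is a hypothetical helper name, not part of any library.
def build_prompt(question: str) -> str:
    """Merge one question into the baseline prompt."""
    return f"""
Please answer the user's question:

{question}
"""


# Each call produces a complete prompt for a different question.
print(build_prompt("What's 2+2?"))
```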

Step 2: Create an Evaluation Dataset

Your evaluation dataset contains the sample inputs you'll feed into your prompt. Since our prompt has only one input (the user's question), the dataset is simply a collection of questions to test with.

[Figure: The eval workflow at the Create an Eval Dataset step: a "Question" column holding the three questions listed below.]

Each question in the dataset will be merged into our prompt. You can assemble a dataset by hand or generate one with Claude. Real-world evaluations might have tens, hundreds, or even thousands of records, but we'll start with just three questions for this example:

  • What's 2+2?
  • How do I make oatmeal?
  • How far away is the Moon?
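
One way to represent these questions in code is a list of records that can be saved as JSON. This is only a sketch: the `"question"` key and the choice of JSON are assumptions, and any format that keeps the inputs fixed between runs would work.

```python
import json

# Assumption: one dict per record, keyed by the prompt's input name.
dataset = [
    {"question": "What's 2+2?"},
    {"question": "How do I make oatmeal?"},
    {"question": "How far away is the Moon?"},
]

# Serialize to JSON text (this string could be written to a file).
serialized = json.dumps(dataset, indent=2)

# Load it back so every evaluation run starts from identical inputs.
loaded = json.loads(serialized)
print(len(loaded))  # 3
```

Using a dict per record, rather than a bare string, leaves room for prompts that take more than one input.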

Step 3: Feed Through Claude

Take each question from your dataset and merge it with your prompt template to create complete prompts. Then send each one to Claude and collect the responses.

[Figure: A prompt with a question placeholder, three test questions such as "What's 2+2?", and Claude's replies such as "2 + 2 = 4".]

For example, the first question becomes a complete prompt, and Claude returns an answer like "2 + 2 = 4". You repeat this for every question in your dataset, building a collection of question-answer pairs.
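
This step might look like the sketch below. The names `run_dataset`, `make_claude_caller`, and `fake_model` are hypothetical. The real caller assumes the `anthropic` Python package is installed and an API key is set in the environment; the model name and `max_tokens` value are yours to choose. The demo uses a stub so it runs offline.

```python
from typing import Callable

PROMPT_TEMPLATE = """
Please answer the user's question:

{question}
"""


def run_dataset(
    questions: list[str], call_model: Callable[[str], str]
) -> list[tuple[str, str]]:
    """Hypothetical helper: return one (question, answer) pair per question."""
    pairs = []
    for question in questions:
        prompt = PROMPT_TEMPLATE.format(question=question)
        pairs.append((question, call_model(prompt)))
    return pairs


def make_claude_caller(model: str) -> Callable[[str], str]:
    """Hypothetical helper: wrap a Messages API call (not run in this demo)."""
    import anthropic  # Assumption: the anthropic package is installed

    client = anthropic.Anthropic()  # Assumption: ANTHROPIC_API_KEY is set

    def call(prompt: str) -> str:
        message = client.messages.create(
            model=model,
            max_tokens=1024,  # Assumed limit
            messages=[{"role": "user", "content": prompt}],
        )
        # Read by block type: the first block isn't always the answer.
        return "".join(
            block.text for block in message.content if block.type == "text"
        )

    return call


def fake_model(prompt: str) -> str:
    """Offline stub that stands in for Claude."""
    return "2 + 2 = 4" if "What's 2+2?" in prompt else "(stub reply)"


questions = ["What's 2+2?", "How do I make oatmeal?", "How far away is the Moon?"]
pairs = run_dataset(questions, fake_model)
print(pairs[0][1])  # 2 + 2 = 4
```

Passing the model call in as an argument keeps the loop testable without spending API calls.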

Step 4: Feed Through a Grader

Now comes the crucial step: objectively measuring the quality of Claude's responses. You take each question-answer pair and feed it into a grader that scores the response.

[Figure: Grader stage of the eval pipeline highlighted: the three question and answer pairs go into a grader, scored 10, 4, and 9.]

The grader assigns scores (typically 1-10) based on answer quality:

  • 10 = Perfect answer with no room for improvement
  • 4 = Adequate, but with clear room for improvement
  • Lower scores indicate poor responses
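
A grader can be built in several ways; one option is to ask a model to apply this scale. The sketch below assumes that approach. The grading prompt wording and the names `parse_score` and `grade` are hypothetical, and a stub replaces the grading model.

```python
import re
from typing import Callable

# Assumed wording for a model-based grader; tune it for your own task.
GRADER_TEMPLATE = """Score the answer from 1 to 10.
10 = perfect, 4 = adequate with room for improvement, lower = poor.
Reply with the number only.

Question: {question}
Answer: {answer}
"""


def parse_score(reply: str) -> int:
    """Hypothetical helper: accept only a bare integer from 1 to 10."""
    text = reply.strip()
    if not re.fullmatch(r"10|[1-9]", text):
        raise ValueError(f"Unexpected grader reply: {reply!r}")
    return int(text)


def grade(question: str, answer: str, call_grader: Callable[[str], str]) -> int:
    """Hypothetical helper: send one pair to the grader and parse its score."""
    prompt = GRADER_TEMPLATE.format(question=question, answer=answer)
    return parse_score(call_grader(prompt))


# The lambda is a stub that always replies "10".
score = grade("What's 2+2?", "2 + 2 = 4", lambda prompt: "10\n")
print(score)  # 10
```

Rejecting malformed replies, instead of guessing at a number, keeps a misbehaving grader from silently skewing the results.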

After scoring all responses, you average the scores. In our example, scores of 10, 4, and 9 average to 23 / 3, reported here as 7.66 (truncated to two decimal places). That single number is your measurement of the prompt's performance.
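
A quick sketch of that arithmetic, assuming a plain unweighted mean, also shows where 7.66 comes from: it is the mean truncated to two decimals, whereas rounding gives 7.67.

```python
import math
from statistics import mean

scores = [10, 4, 9]

# Assumption: every question carries equal weight.
average = mean(scores)

rounded = round(average, 2)
truncated = math.floor(average * 100) / 100  # Drop digits past two decimals

print(rounded)    # 7.67
print(truncated)  # 7.66
```

Either convention works as long as you apply the same one to every prompt version.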

[Figure: All four eval stages, with the grader scoring answers such as "Add hot water to dry oatmeal." and averaging the scores.]

Step 5: Change Prompt and Repeat

With your baseline score established, you can modify your prompt and run the entire process again on the same dataset to see whether your changes improve the score.
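
Repeating the process is easier when Steps 3 and 4 live in one function that takes the prompt template as an argument. This is a minimal sketch: `evaluate` and both stubs are hypothetical, and the stub grader simply replays the example scores of 10, 4, and 9, assumed to follow the order of the questions.

```python
from statistics import mean
from typing import Callable


def evaluate(
    template: str,
    questions: list[str],
    call_model: Callable[[str], str],
    grade: Callable[[str, str], int],
) -> float:
    """Hypothetical helper: run every question, grade it, return the mean."""
    scores = []
    for question in questions:
        answer = call_model(template.format(question=question))  # Step 3
        scores.append(grade(question, answer))                   # Step 4
    return mean(scores)


PROMPT_V1 = "\nPlease answer the user's question:\n\n{question}\n"

# Assumption: the example scores map to the questions in this order.
EXAMPLE_SCORES = {
    "What's 2+2?": 10,
    "How do I make oatmeal?": 4,
    "How far away is the Moon?": 9,
}

baseline = evaluate(
    PROMPT_V1,
    list(EXAMPLE_SCORES),
    call_model=lambda prompt: "(stub reply)",         # Stand-in for Claude
    grade=lambda question, answer: EXAMPLE_SCORES[question],  # Ignores the answer
)
print(round(baseline, 2))  # 7.67
```

To test a revision, you would pass a new template while keeping the questions, model, and grader unchanged, so the prompt is the only thing you changed between runs.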

[Figure: The five-step eval workflow with the last step, "Change Prompt and Repeat", highlighted and the revised prompt shown below.]

For example, you might extend the original prompt with a more specific instruction:

python
question = "What's 2+2?"  # Example input; the f-string needs this defined first
prompt = f"""
Please answer the user's question:

{question}

Answer the question with ample detail
"""

Prompt Scoring

The value of this workflow is that it gives you an objective measurement of prompt performance. You can compare scores across prompt versions to determine which performs better.

[Figure: Prompt v1 scored 7.66, and prompt v2, which adds "Answer the question with ample detail", scored 8.7.]

In our example:

  • Prompt v1 scored 7.66
  • Prompt v2 scored 8.7

The higher score for v2 is measurable evidence that adding "Answer the question with ample detail" improved the prompt's performance on this dataset; the larger the dataset, the more you can trust that comparison. You can then use the better-performing version or keep iterating toward higher scores.
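
That decision can be written as a small rule. In this sketch, `choose_version` and the `min_gain` threshold of 0.5 are assumptions for illustration; the threshold is one possible guard against switching prompts over a tiny difference.

```python
def choose_version(
    scores: dict[str, float], current: str, candidate: str, min_gain: float = 0.5
) -> str:
    """Hypothetical helper: adopt the candidate only if it gains at least min_gain."""
    gain = scores[candidate] - scores[current]
    return candidate if gain >= min_gain else current


# Scores from the example; the default min_gain of 0.5 is an assumed value.
scores = {"v1": 7.66, "v2": 8.7}

print(round(scores["v2"] - scores["v1"], 2))  # 1.04
print(choose_version(scores, "v1", "v2"))     # v2
```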

This systematic approach replaces guesswork with measurement and gives you a repeatable framework for improving prompts. Implementing an effective grader is the complex part, but this workflow is a solid foundation for building your own evaluation system.