Resources in MCP let your server expose data that your application can include directly in prompts, with no tool call needed to fetch it. This is a more efficient way to provide context to AI models like Claude.

Understanding the Resource Flow

To populate the autocomplete list, the MCP client reads docs://documents from the MCP server and returns the document names to your code.

When a user wants to access resource content, the flow works like this:

  • The user asks about a resource (like "@report.pdf")
  • Your code needs a list of document names for autocomplete
  • The MCP client sends a ReadResourceRequest to the MCP server
  • The server responds with a ReadResourceResult containing the resource data
  • Your code uses this data to fill the autocomplete list or puts it directly into the prompt
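
The request and response steps above can be sketched at the message level. MCP uses JSON-RPC 2.0, and a ReadResourceRequest travels as a "resources/read" call. This is a minimal sketch: build_read_request and fake_server are hypothetical helpers standing in for the SDK and a real server, and the document name notes.md is made up.

```python
import json


def build_read_request(request_id: int, uri: str) -> str:
    """Hypothetical helper: serialize a resources/read call as JSON-RPC 2.0."""
    return json.dumps({
        "jsonrpc": "2.0",
        "id": request_id,
        "method": "resources/read",
        "params": {"uri": uri},
    })


def fake_server(raw_request: str) -> str:
    """Hypothetical stand-in for the server: always replies with a document list."""
    request = json.loads(raw_request)
    names = ["report.pdf", "notes.md"]  # Assumption: example document names
    return json.dumps({
        "jsonrpc": "2.0",
        "id": request["id"],  # The reply echoes the request id
        "result": {"contents": [{
            "uri": request["params"]["uri"],
            "mimeType": "application/json",
            "text": json.dumps(names),
        }]},
    })


response = json.loads(fake_server(build_read_request(1, "docs://documents")))
content = response["result"]["contents"][0]
doc_names = json.loads(content["text"])  # The list arrives as a JSON string
print(doc_names)  # ['report.pdf', 'notes.md']
```

The document list is a JSON string nested inside the text field, so it needs a second parsing step after the message itself is decoded.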

Implementing Resource Reading

To read resources from your MCP client, you'll need to implement a read_resource function. First, add the necessary imports:

python
import json
from typing import Any
from mcp import types
from pydantic import AnyUrl

The core function makes a request to your MCP session and processes the response:

python
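async def read_resource(self, uri: str) -> Any:
    # Send the request; AnyUrl validates the URI string
    result = await self.session().read_resource(AnyUrl(uri))
    # The result holds a list of contents; use the first entry
    resource = result.contents[0]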

Handling Different Resource Types

Resources can return different types of content, so the rest of read_resource checks the MIME type and parses accordingly:

python
    if isinstance(resource, types.TextResourceContents):
        # Parse JSON into Python objects
        if resource.mimeType == "application/json":
            return json.loads(resource.text)

        # Return any other text unchanged
        return resource.text

This approach handles two main scenarios:

  • JSON resources that need parsing
  • Plain text resources that can be returned as-is
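
Binary resources match neither case, so read_resource returns None for them. One possible extension is sketched here, assuming you want raw bytes back. TextContents and BlobContents are hypothetical stand-ins for the SDK's TextResourceContents and BlobResourceContents, and parse_contents is a hypothetical helper.

```python
import base64
import json
from dataclasses import dataclass
from typing import Any, Optional, Union


@dataclass
class TextContents:
    """Hypothetical stand-in for types.TextResourceContents."""
    text: str
    mimeType: Optional[str] = None


@dataclass
class BlobContents:
    """Hypothetical stand-in for types.BlobResourceContents."""
    blob: str  # Base64-encoded binary data
    mimeType: Optional[str] = None


def parse_contents(resource: Union[TextContents, BlobContents]) -> Any:
    """Hypothetical helper: return parsed JSON, plain text, or raw bytes."""
    if isinstance(resource, TextContents):
        if resource.mimeType == "application/json":
            return json.loads(resource.text)
        return resource.text
    # Assumption: callers want decoded bytes for binary resources
    return base64.b64decode(resource.blob)


print(parse_contents(TextContents('["report.pdf"]', "application/json")))  # ['report.pdf']
print(parse_contents(TextContents("hello", "text/plain")))  # hello
print(parse_contents(BlobContents("aGk=", "application/octet-stream")))  # b'hi'
```

Keeping the parsing separate from the network call also lets you test it without a running server.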

Testing Resource Access

In the MCP Inspector's Resources tab, reading docs://documents/report.pdf returns the mimeType "text/plain" along with the report text.

You can also verify the implementation in your application. When you type "@" and start entering a resource name, you should see an autocomplete list of available resources. Selecting one includes its contents directly in your prompt.
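
A rough sketch of how an application might wire up that behavior follows. It assumes an in-memory DOCS dictionary and a fake read_resource in place of the real client. The complete and build_prompt helpers, the mention pattern, and the document tag format are all hypothetical choices.

```python
import asyncio
import re
from typing import Any, List

# Assumption: example content standing in for the server's documents
DOCS = {"report.pdf": "Example report text.", "notes.md": "Example notes."}


async def read_resource(uri: str) -> Any:
    """Fake client call: returns the name list or one document's text."""
    if uri == "docs://documents":
        return list(DOCS)
    return DOCS[uri.rsplit("/", 1)[1]]


async def complete(prefix: str) -> List[str]:
    """Hypothetical helper: names that match what was typed after '@'."""
    names = await read_resource("docs://documents")
    return [name for name in names if name.startswith(prefix)]


async def build_prompt(query: str) -> str:
    """Hypothetical helper: prepend each mentioned document to the query."""
    known = set(await read_resource("docs://documents"))
    # The pattern must end on a word character, so trailing punctuation is dropped
    mentions = re.findall(r"@([\w.-]*\w)", query)
    blocks = []
    for name in dict.fromkeys(mentions):  # Skip duplicates, keep order
        if name in known:
            text = await read_resource(f"docs://documents/{name}")
            blocks.append(f'<document id="{name}">\n{text}\n</document>')
    return "\n".join(blocks + [query])


print(asyncio.run(complete("rep")))  # ['report.pdf']
print(asyncio.run(build_prompt("What is in @report.pdf?")))
```

Checking mentions against the document list first means an unrecognized "@" name is left as ordinary text instead of causing a failed read.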

The key advantage of this approach is efficiency: Claude receives the document content with the first request and needs no additional tool calls to fetch it.

Resource vs Tool Usage

Resources are particularly useful when:

  • You have static or semi-static content that's frequently referenced
  • You want to reduce the number of API calls
  • The content should be immediately available in the prompt context

Tools, by contrast, are better for dynamic operations or for cases where the model should decide, based on the conversation, whether to access certain information.
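
The difference can be illustrated by counting model calls. This toy sketch assumes a hypothetical FakeModel that requests the document through a tool whenever it is missing from the prompt. The function names and message shapes are invented for illustration and do not mirror any real API.

```python
# Assumption: example content for a single document
DOCS = {"report.pdf": "Example report text."}


class FakeModel:
    """Hypothetical model that counts how many times it is called."""

    def __init__(self) -> None:
        self.calls = 0

    def respond(self, prompt: str) -> dict:
        self.calls += 1
        if DOCS["report.pdf"] in prompt:
            return {"type": "answer", "text": "A summary of the report."}
        # The document is missing, so ask for it through a tool
        return {"type": "tool_call", "doc": "report.pdf"}


def calls_with_resource(question: str) -> int:
    """The application decides: it adds the document before the first call."""
    model = FakeModel()
    model.respond(DOCS["report.pdf"] + "\n" + question)
    return model.calls


def calls_with_tool(question: str) -> int:
    """The model decides: each tool request costs another round trip."""
    model = FakeModel()
    prompt = question
    reply = model.respond(prompt)
    while reply["type"] == "tool_call":
        prompt += "\n" + DOCS[reply["doc"]]
        reply = model.respond(prompt)
    return model.calls


print(calls_with_resource("Summarize the report."))  # 1
print(calls_with_tool("Summarize the report."))  # 2
```

The trade-off is that a resource adds its full content to the prompt whether or not the model needs it, while a tool fetches content only on request.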