When building applications with Claude, understanding the complete request lifecycle helps you architect better systems and debug issues more effectively. Let's walk through what happens when a user sends a message to your AI-powered chat application.

[Figure: Chat window with a message from "You" reading "What is quantum computing?", a blank input box, and a Send button.]

The Complete Request Flow

The journey from user input to AI response involves five distinct steps: Request to Server, Request to Vertex, Model Processing, Response to Server, and Response to Client. Each step has to succeed before the user sees the "magical" response they expect.

[Figure: Request to Server stage. A web or mobile app sends "What is quantum computing?" to your server, not directly to Vertex.]

Why You Need a Server

Never make API requests directly from client-side code. Here's why:

  • API requests require secret credentials that must stay secure
  • Exposing credentials in client code makes them visible to anyone
  • Your server acts as a secure intermediary between your app and Vertex

Always route requests through a server that you control and secure.
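Here is a minimal sketch of what that intermediary might look like. The function name handle_chat, the "message" and "reply" JSON keys, and the call_claude callback are all hypothetical; in a real app you would attach this logic to a route in your web framework. The point is that the client sends plain text and gets plain text back, while anything that touches credentials stays inside call_claude on the server.

```python
import json
from typing import Callable


def handle_chat(raw_body: bytes, call_claude: Callable[[str], str]) -> tuple[int, bytes]:
    """Hypothetical endpoint logic: returns (HTTP status, JSON response body)."""
    try:
        payload = json.loads(raw_body)
    except ValueError:  # malformed JSON or undecodable bytes
        return 400, json.dumps({"error": "invalid JSON"}).encode()

    # "message" is an assumed key; validate it before paying for a model call.
    text = payload.get("message") if isinstance(payload, dict) else None
    if not isinstance(text, str) or not text.strip():
        return 400, json.dumps({"error": "message is required"}).encode()

    # call_claude is where the server-side credentials would be used.
    reply = call_claude(text)
    return 200, json.dumps({"reply": reply}).encode()


def fake_claude(text: str) -> str:
    """Stand-in for the real Vertex call, so the sketch runs offline."""
    return f"You asked: {text}"


status, body = handle_chat(b'{"message": "What is quantum computing?"}', fake_claude)
print(status, body.decode())
# 200 {"reply": "You asked: What is quantum computing?"}
```

Passing the model call in as an argument also lets you test the endpoint without network access or credentials.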

Making the API Request

Your server communicates with Vertex using either Anthropic's SDKs or Google's official Vertex SDKs. Anthropic provides official SDKs for several languages, including Python, TypeScript, Go, and Ruby.

[Figure: Request to Vertex stage. Your server's Anthropic SDK, or a plain HTTP request, sends the fields listed below to Vertex.]

Every request must include these key fields:

  • Google Cloud Credentials - Authorize your request on Google Cloud
  • Model - Name of the specific model to use
  • Messages - List containing the user's input text
  • Max Tokens - Limits how many tokens the model can generate

The user's input gets placed inside a "user" message, which then goes into a list of messages sent to the API.
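The following sketch shows where each of the four fields might end up, once through Anthropic's Python SDK and once as a plain HTTP request. The helper names are hypothetical, and the project ID, model name, and access token are placeholders for your own values. The plain HTTP request uses the global endpoint.

```python
import json
import urllib.request


def build_params(user_text: str, model: str, max_tokens: int = 1024) -> dict:
    """Hypothetical helper: wraps the input in a "user" message inside a list."""
    return {
        "model": model,
        "max_tokens": max_tokens,
        "messages": [{"role": "user", "content": user_text}],
    }


def send_with_sdk(params: dict, project_id: str, region: str):
    """Sends the request with the SDK (assumes `anthropic[vertex]` is installed)."""
    from anthropic import AnthropicVertex

    # No credentials passed here: assumes Google Cloud Application Default
    # Credentials are already configured on the server.
    client = AnthropicVertex(project_id=project_id, region=region)
    return client.messages.create(**params)


def build_http_request(params: dict, project_id: str,
                       access_token: str) -> urllib.request.Request:
    """Builds (but does not send) the equivalent plain HTTP request."""
    # Global endpoint URL: the model name goes in the URL, not the body.
    url = (
        f"https://aiplatform.googleapis.com/v1/projects/{project_id}"
        f"/locations/global/publishers/anthropic/models/{params['model']}:rawPredict"
    )
    body = {key: value for key, value in params.items() if key != "model"}
    body["anthropic_version"] = "2026-10-21"
    return urllib.request.Request(
        url,
        data=json.dumps(body).encode(),
        headers={
            "Authorization": f"Bearer {access_token}",  # Google Cloud credentials
            "Content-Type": "application/json",
        },
        method="POST",
    )


# Placeholder values only; nothing is sent over the network here.
params = build_params("What is quantum computing?", model="YOUR_MODEL")
request = build_http_request(params, "YOUR_PROJECT", "YOUR_TOKEN")
print(request.full_url)
```

The SDK version is shorter because it handles authentication and URL construction for you.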

Inside Claude: Text Generation Process

Once Vertex receives your request, Claude processes it through four stages: Tokenization, Embedding, Contextualization, and Generation.

[Figure: Tokenization. The input "What is quantum computing?" split into tokens "What", "is", "quantum", "computing", "?".]

Tokenization

Claude first breaks down the input text into smaller chunks called tokens. These can be whole words, parts of words, spaces, or symbols. For simplicity, think of each word as one token.
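A toy tokenizer makes the "one word, one token" simplification concrete. This regular-expression splitter is a hypothetical stand-in, not Claude's tokenizer: it drops spaces and never splits a word into parts, so its token counts will not match the ones the API reports.

```python
import re


def toy_tokenize(text: str) -> list[str]:
    """Hypothetical tokenizer: one token per word and per punctuation mark."""
    # \w+ matches a run of word characters; [^\w\s] matches a single symbol.
    return re.findall(r"\w+|[^\w\s]", text)


tokens = toy_tokenize("What is quantum computing?")
print(tokens)  # ['What', 'is', 'quantum', 'computing', '?']
```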

Embedding

Each token gets converted into an embedding - a long list of numbers that represents the token's possible meanings before any context is applied. Think of embeddings as number-based definitions.

[Figure: Embedding step. Tokens "What", "is", "quantum", "computing", and "?" each map to a column of decimals such as -0.34, 0.87.]
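You can picture this step as a table lookup. In the sketch below, the vocabulary, the vector length of 4, and the random numbers are all assumptions for illustration; a real model learns much longer vectors during training.

```python
import random

DIM = 4  # assumed size, kept tiny for readability
vocab = ["What", "is", "quantum", "computing", "?", "a", "leap"]  # hypothetical

# Random values stand in for learned ones; the seed keeps runs repeatable.
rng = random.Random(0)
table = {token: [rng.uniform(-1, 1) for _ in range(DIM)] for token in vocab}


def embed(tokens: list[str]) -> list[list[float]]:
    """Looks up one vector per token, ignoring the surrounding tokens."""
    return [table[token] for token in tokens]


in_computing = embed(["quantum", "computing"])[0]
in_leap = embed(["a", "quantum", "leap"])[1]
print(in_computing == in_leap)  # True
```

The lookup returns the same vector for "quantum" in both phrases, which is why a separate step is needed to work out the intended meaning.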

Contextualization

Since words can have multiple meanings, Claude uses context to determine the right interpretation. The word "quantum" could refer to physics, refer to computing, or simply mean "very small". The surrounding words clarify which meaning is intended.

[Figure: Four meanings branch from "quantum", including a discrete, indivisible unit of a physical quantity, from Latin "quantus".]

During contextualization, each embedding gets adjusted based on other tokens in the sequence, emphasizing the meaning that makes the most sense in context.

[Figure: Contextualization highlighted among Claude's four stages, with curved lines linking five columns of embedding numbers.]
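One common way language models make this adjustment is scaled dot-product attention, where each vector becomes a weighted average of the vectors in the sequence. The sketch below is a stripped-down version, not Claude's implementation: it leaves out learned projections, masking, and stacked layers, and its two-number embeddings are made up so that the first number loosely means "physics" and the second "computing".

```python
import math


def softmax(scores: list[float]) -> list[float]:
    """Turns raw scores into weights that sum to 1."""
    top = max(scores)  # subtracting the max avoids overflow in exp()
    exps = [math.exp(s - top) for s in scores]
    total = sum(exps)
    return [e / total for e in exps]


def contextualize(vectors: list[list[float]]) -> list[list[float]]:
    """Replaces each vector with a similarity-weighted average of all vectors."""
    dim = len(vectors[0])
    result = []
    for query in vectors:
        scores = [sum(q * k for q, k in zip(query, key)) / math.sqrt(dim)
                  for key in vectors]
        weights = softmax(scores)
        result.append([sum(w * v[i] for w, v in zip(weights, vectors))
                       for i in range(dim)])
    return result


# Made-up embeddings: "quantum" starts halfway between the two meanings.
quantum, physics, computing = [0.5, 0.5], [1.0, 0.0], [0.0, 1.0]

near_physics = contextualize([quantum, physics])[0]
near_computing = contextualize([quantum, computing])[0]
print(near_physics)    # [0.75, 0.25]
print(near_computing)  # [0.25, 0.75]
```

The same starting vector for "quantum" ends up leaning toward whichever word it appears with.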

Generation

The contextualized embeddings pass through an output layer that produces a probability for each possible next token. Claude doesn't always pick the highest-probability token - it samples from the distribution, so likely tokens are chosen most often but less likely ones sometimes appear. This produces more natural, varied responses.

[Figure: Next-word probabilities from the output layer: 30% "Quantum", 23% "Great", 19% "Are", 10% "What", 10% "This", and 8% "To".]
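Using those example probabilities, this sketch contrasts always taking the top candidate with weighted random sampling. The function names are hypothetical, and plain weighted sampling is an assumption that stands in for whatever exact procedure the model uses.

```python
import random
from collections import Counter

probs = {"Quantum": 0.30, "Great": 0.23, "Are": 0.19,
         "What": 0.10, "This": 0.10, "To": 0.08}


def pick_greedy(probs: dict[str, float]) -> str:
    """Always returns the most likely candidate."""
    return max(probs, key=probs.get)


def pick_sampled(probs: dict[str, float], rng: random.Random) -> str:
    """Assumed strategy: draw one candidate in proportion to its probability."""
    return rng.choices(list(probs), weights=list(probs.values()), k=1)[0]


print(pick_greedy(probs))  # Quantum

rng = random.Random(42)
counts = Counter(pick_sampled(probs, rng) for _ in range(10_000))
print(counts.most_common())
```

Greedy selection returns "Quantum" every time, while sampling returns it only about 30% of the time. That is why the same prompt can produce different answers.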

After selecting a token, Claude appends it to the sequence and repeats the process, using the longer sequence to predict the next token.

When Generation Stops

[Figure: Output tokens "Quantum mechanics is a form of computing." then an end-of-sequence token, with the three stop checks below.]

After each token is generated, three conditions determine whether generation stops:

  • Max tokens reached - Has it hit the limit you specified?
  • Natural ending - Did it generate an end-of-sequence token?
  • Stop sequence - Did it generate one of the stop phrases you specified in the request?

The end-of-sequence token is a special signal (not visible text) that Claude uses to indicate it has reached a natural conclusion.
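The generation loop and its three stop checks can be sketched as follows. The generate function, the "<eos>" marker, the order of the checks, and the scripted next_token callback are assumptions for illustration. The returned labels mirror the API's stop reason values end_turn, stop_sequence, and max_tokens.

```python
from typing import Callable, Sequence

EOS = "<eos>"  # hypothetical marker for the end-of-sequence token


def generate(prompt: list[str], next_token: Callable[[list[str]], str],
             max_tokens: int, stop_sequences: Sequence[str] = ()) -> tuple[str, str]:
    """Returns (generated text, stop reason)."""
    output: list[str] = []
    while True:
        # Each prediction sees the prompt plus everything generated so far.
        token = next_token(prompt + output)
        if token == EOS:  # natural ending; the marker is not added to the text
            return "".join(output), "end_turn"
        output.append(token)
        text = "".join(output)
        for stop in stop_sequences:
            if stop in text:  # cut the text just before the stop phrase
                return text[:text.index(stop)], "stop_sequence"
        if len(output) >= max_tokens:
            return text, "max_tokens"


prompt = ["What", " is", " quantum", " computing", "?"]
script = ["Quantum", " mechanics", " is", " a", " form", " of", " computing", ".", EOS]


def scripted(sequence: list[str]) -> str:
    """Stand-in for the model: replays a fixed list of tokens."""
    return script[len(sequence) - len(prompt)]


print(generate(prompt, scripted, max_tokens=50))
# ('Quantum mechanics is a form of computing.', 'end_turn')
print(generate(prompt, scripted, max_tokens=3))
# ('Quantum mechanics is', 'max_tokens')
print(generate(prompt, scripted, max_tokens=50, stop_sequences=[" of"]))
# ('Quantum mechanics is a form', 'stop_sequence')
```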

The Response

[Figure: Vertex sends the response back to the Anthropic SDK on your server, with the output text placed into an "assistant" message.]

Once generation completes, Vertex sends a response back to your server containing:

  • Message - The generated text
  • Usage - Count of input and output tokens
  • Stop Reason - Why the model stopped generating
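Here is one way your server might read those three pieces from the raw JSON. The field names follow the Messages API response format, but the sample is trimmed, its text and token counts are made up, and the summarize helper is hypothetical.

```python
def summarize(response: dict) -> dict:
    """Hypothetical helper: pulls out the text, usage, and stop reason."""
    # The message content is a list of blocks; keep only the text blocks.
    text = "".join(block["text"] for block in response["content"]
                   if block["type"] == "text")
    usage = response["usage"]
    return {
        "text": text,
        "total_tokens": usage["input_tokens"] + usage["output_tokens"],
        # "max_tokens" means the reply was cut off at your limit.
        "truncated": response["stop_reason"] == "max_tokens",
    }


# Trimmed sample with made-up values, for illustration only.
sample = {
    "role": "assistant",
    "content": [{"type": "text", "text": "Quantum computing uses qubits."}],
    "usage": {"input_tokens": 12, "output_tokens": 8},
    "stop_reason": "end_turn",
}

summary = summarize(sample)
print(summary)
# {'text': 'Quantum computing uses qubits.', 'total_tokens': 20, 'truncated': False}
```

The usage numbers are useful for server-side logging, and the truncated flag tells you when to consider a higher token limit.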

Your server then forwards the generated text to your client application, where it appears in the chat interface.

[Figure: "Generated text" arrow from Your Server to the Web or Mobile App, where the AI reply to "Define quantum computing" appears.]

The Complete Picture

This entire process - from user input through tokenization, embedding, contextualization, generation, and back to the user - typically takes seconds. Knowing each step helps you build more robust applications and pinpoint where a failure occurred.

[Figure: A web or mobile app sends "What is quantum computing?" to your server, whose Anthropic SDK sends a request to Vertex and gets a reply.]

The key takeaways: always use a server as an intermediary, remember that text is generated iteratively one token at a time, and check the response metadata to monitor usage and see why the model stopped.