Agents represent a shift from the structured workflows we explored earlier. Workflows excel when you know the exact steps needed to complete a task; agents are the better fit when those steps aren't known in advance. Instead of defining a rigid sequence, you give Claude a goal and a set of tools, then let it figure out how to combine those tools to achieve the goal.

[Figure: A "Goal" and a set of "Tools" feed into Claude, which produces a plan to use those tools to achieve the goal.]

This flexibility makes agents attractive to developers. You can build an agent once, check that it works reasonably well, and then deploy it to handle a wide variety of tasks. However, this approach has significant drawbacks in reliability and cost, which we'll explore later.
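One way to picture an agent is as a loop in which the model, not your code, picks each next step. The sketch below is a minimal version under a few assumptions: `run_agent`, the message and action dictionaries, and `max_steps` are hypothetical names, and `fake_model` is a scripted stand-in for Claude rather than a real API call.

```python
from typing import Any, Callable

Message = dict[str, Any]


def run_agent(
    goal: str,
    tools: dict[str, Callable[..., str]],
    model: Callable[[list[Message]], dict[str, Any]],
    max_steps: int = 10,  # assumption: a cap to stop runaway loops
) -> str:
    """Hypothetical agent loop: ask the model, run its tool, repeat."""
    messages: list[Message] = [{"role": "user", "content": goal}]
    for _ in range(max_steps):
        action = model(messages)  # the model decides the next step
        if action["type"] == "answer":
            return action["text"]
        # Run the requested tool and feed the result back to the model.
        result = tools[action["name"]](**action["args"])
        messages.append({"role": "tool", "content": result})
    raise RuntimeError("step limit reached without an answer")


def fake_model(messages: list[Message]) -> dict[str, Any]:
    """Scripted stand-in for Claude: call one tool, then answer."""
    last = messages[-1]
    if last["role"] == "user":
        return {"type": "tool_call", "name": "get_current_datetime", "args": {}}
    return {"type": "answer", "text": f"It is {last['content']}."}


# A fixed clock value (assumption) keeps the example repeatable.
tools = {"get_current_datetime": lambda: "2030-03-10 09:00"}
answer = run_agent("What's the time?", tools, fake_model)
print(answer)  # It is 2030-03-10 09:00.
```

Nothing in `run_agent` names a particular task or sequence of steps, so the same loop can serve many different goals.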

How Tools Make the Agent

The power of agents lies in their ability to combine simple tools in ways you didn't explicitly plan for. Consider the basic set of datetime tools we covered earlier in the course:

[Figure: Table of the three datetime tools listed below, noting that we rely on Claude's ability to combine tools.]

  • get_current_datetime - Returns the current date and time
  • add_duration_to_datetime - Adds time to a given date
  • set_reminder - Creates a reminder for a specific time
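To show how little each tool needs to do, here is a rough sketch of the three. The tool names come from the list; the parameters of `add_duration_to_datetime` and `set_reminder` and the in-memory `reminders` list are this sketch's own and may differ from the versions used earlier in the course.

```python
from datetime import datetime, timedelta

FORMAT = "%Y-%m-%d %H:%M:%S"
reminders: list[dict[str, str]] = []  # hypothetical in-memory store


def get_current_datetime(date_format: str = FORMAT) -> str:
    """Return the current local date and time."""
    return datetime.now().strftime(date_format)


def add_duration_to_datetime(start: str, days: int = 0, hours: int = 0) -> str:
    """Add days and hours to a timestamp (assumed signature)."""
    result = datetime.strptime(start, FORMAT) + timedelta(days=days, hours=hours)
    return result.strftime(FORMAT)


def set_reminder(content: str, timestamp: str) -> str:
    """Store a reminder and return a confirmation (assumed signature)."""
    reminders.append({"content": content, "timestamp": timestamp})
    return f"Reminder set for {timestamp}"


later = add_duration_to_datetime("2030-03-10 08:00:00", days=11)
print(later)  # 2030-03-21 08:00:00
print(set_reminder("Call the dentist", later))  # Reminder set for 2030-03-21 08:00:00
```

Because the tools share one timestamp format, the output of one can be passed straight into another.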

Each tool is simple on its own, but Claude can combine them to handle diverse requests:

[Figure: Six tasks mapped to their tool call chains, such as a reminder for March 21, 2030 at 8AM that calls only set_reminder.]

For "What's the time?", Claude simply calls get_current_datetime. For "What day of the week is it in 11 days?", it chains get_current_datetime followed by add_duration_to_datetime. More complex requests like "Set a reminder to go to the gym next Wednesday" require all three tools in sequence.
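The two longer chains can be traced by hand. In this sketch the clock is frozen at an arbitrary date, the tool signatures and the `calls` log are assumptions, and "next Wednesday" is read as the first Wednesday after today. The code plays the part of Claude by choosing the arguments between calls.

```python
from datetime import datetime, timedelta

calls: list[str] = []  # hypothetical log of which tools were used


def get_current_datetime() -> datetime:
    calls.append("get_current_datetime")
    return datetime(2030, 3, 10, 9, 0)  # frozen clock (assumption): a Sunday


def add_duration_to_datetime(start: datetime, days: int) -> datetime:
    calls.append("add_duration_to_datetime")
    return start + timedelta(days=days)


def set_reminder(content: str, when: datetime) -> str:
    calls.append("set_reminder")
    return f"{content} on {when:%Y-%m-%d}"


# "What day of the week is it in 11 days?" uses two tools.
weekday = add_duration_to_datetime(get_current_datetime(), 11).strftime("%A")
print(weekday)  # Thursday

# "Set a reminder to go to the gym next Wednesday" uses all three.
calls.clear()
now = get_current_datetime()
# weekday() counts Monday as 0, so Wednesday is 2; "or 7" skips today.
days_ahead = (2 - now.weekday()) % 7 or 7
reminder = set_reminder("Go to the gym", add_duration_to_datetime(now, days_ahead))
print(reminder)  # Go to the gym on 2030-03-13
print(calls)  # the three tool names, in the order they were called
```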

Claude can also recognize when it needs more information. When asked "When does my 90-day warranty expire?", it has no start date to work from, so it first asks the user when they obtained the warranty, then passes that date to add_duration_to_datetime to calculate the expiration date.
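A small sketch of that exchange follows. The `next_turn` function is a hypothetical stand-in for Claude's decision (Claude makes it from the conversation, with no hard-coded check), and the wording, the tool signature, and the start date are assumptions.

```python
from datetime import date, timedelta
from typing import Optional


def add_duration_to_datetime(start: str, days: int) -> str:
    """Add days to an ISO date string (assumed signature)."""
    return (date.fromisoformat(start) + timedelta(days=days)).isoformat()


def next_turn(start_date: Optional[str]) -> str:
    """Hypothetical stand-in for Claude's reply to the warranty question."""
    if start_date is None:
        # The tool needs a start date, so ask instead of guessing one.
        return "When did you get the warranty?"
    expires = add_duration_to_datetime(start_date, 90)
    return f"Your warranty expires on {expires}."


first = next_turn(None)
second = next_turn("2030-01-15")  # assumed answer from the user
print(first)   # When did you get the warranty?
print(second)  # Your warranty expires on 2030-04-15.
```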

Tools Should Be Abstract

The key to building effective agents is to provide reasonably abstract tools rather than hyper-specialized ones. Claude Code is a good example of this principle.

[Figure: Claude Code's generic tools, including LS to list files, versus specialized tools it lacks, such as "Create Migration".]

Claude Code has access to generic, flexible tools, including:

  • bash - Run commands
  • glob - Find files
  • grep - Search file contents
  • read - Read a file
  • write - Create a file
  • edit - Edit a file
  • webfetch - Fetch a URL
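To see how far generic tools go, here are toy versions of glob, grep, and edit used to rename a function across files. These are not Claude Code's implementations: the signatures, the sample files, and the plain text replacement in `edit` are all assumptions for illustration.

```python
import re
import tempfile
from pathlib import Path


def glob(root: Path, pattern: str) -> list[Path]:
    """Toy glob (assumed signature): find files matching a pattern."""
    return sorted(root.glob(pattern))


def grep(pattern: str, paths: list[Path]) -> list[Path]:
    """Toy grep (assumed signature): keep files whose text matches a regex."""
    return [p for p in paths if re.search(pattern, p.read_text())]


def edit(path: Path, old: str, new: str) -> None:
    """Toy edit (assumed signature): replace every occurrence of a string."""
    path.write_text(path.read_text().replace(old, new))


with tempfile.TemporaryDirectory() as tmp:
    root = Path(tmp)
    # Hypothetical project: two files use old_name, one does not.
    (root / "app.py").write_text("from util import old_name\nold_name()\n")
    (root / "util.py").write_text("def old_name():\n    pass\n")
    (root / "other.py").write_text("print('hi')\n")

    # Chain the tools: find files, filter by content, then edit each match.
    matches = grep(r"\bold_name\b", glob(root, "**/*.py"))
    for path in matches:
        edit(path, "old_name", "new_name")

    changed = [p.name for p in matches]
    remaining = grep("old_name", glob(root, "**/*.py"))

print(changed)    # ['app.py', 'util.py']
print(remaining)  # []
```

None of the three functions knows anything about renaming; the task comes entirely from how they are chained.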

Notice what Claude Code doesn't have: specialized tools like "Refactor", "Run Tests", or "Install Dependencies". Instead, it accomplishes these tasks by combining the basic tools it does have. To install dependencies, for example, it reads the project files to understand the configuration, then uses bash to run the appropriate installation commands.
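The read-then-bash pattern might look like the sketch below. The in-memory `files` dictionary, the `read` and `bash` stubs, and `install_dependencies` are hypothetical; the branches stand in for a judgment Claude would make after looking at the files, and `bash` only records commands instead of running them.

```python
import json

commands: list[str] = []  # hypothetical record of what bash was asked to run


def read(files: dict[str, str], name: str) -> str:
    """Stub for the read tool, backed by an in-memory project."""
    return files[name]


def bash(command: str) -> None:
    """Stub for the bash tool: records the command without executing it."""
    commands.append(command)


def install_dependencies(files: dict[str, str]) -> None:
    """Hypothetical stand-in for Claude's reasoning, not a tool itself."""
    if "package.json" in files:
        config = json.loads(read(files, "package.json"))
        # A value like "pnpm@9.0.0" names the manager; assume npm if absent.
        manager = config.get("packageManager", "npm").split("@")[0]
        bash(f"{manager} install")
    elif "requirements.txt" in files:
        bash("pip install -r requirements.txt")


install_dependencies({"package.json": '{"packageManager": "pnpm@9.0.0"}'})
install_dependencies({"requirements.txt": "requests\n"})
print(commands)  # ['pnpm install', 'pip install -r requirements.txt']
```

A dedicated install tool would need a branch like these for every ecosystem it supports, whereas read and bash stay the same for all of them.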

Best Practice: Provide Reasonably Abstract Tools

When building agents, focus on tools that Claude can combine creatively rather than tools that solve one specific problem. Consider a social media video creation agent:

[Figure: Four tools for a social media video agent, listed below; bash gives access to FFMPEG to stitch images and sound into video.]

Effective tools for this agent might include:

  • bash - Provides access to FFMPEG for video processing
  • generate_image - Creates images from text prompts
  • text_to_speech - Converts text to audio
  • post_media - Publishes content to social media
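One plausible way to chain these four tools is sketched below. All four are stubs with assumed signatures that only log their use, the file names and prompts are made up, and the FFMPEG options shown are one common way to loop a still image over an audio track, not necessarily the command Claude would choose.

```python
import shlex

calls: list[str] = []  # hypothetical log of tool use


def generate_image(prompt: str) -> str:
    calls.append("generate_image")
    return "slide.png"  # stub: assumed output file name


def text_to_speech(text: str) -> str:
    calls.append("text_to_speech")
    return "narration.mp3"  # stub: assumed output file name


def bash(command: str) -> str:
    calls.append("bash")
    return command  # stub: echoes the command instead of running it


def post_media(path: str) -> str:
    calls.append("post_media")
    return f"posted {path}"


image = generate_image("A title slide about Python programming")
audio = text_to_speech("Welcome to this short introduction to Python.")
# Loop the image as video and stop when the shorter input (the audio) ends.
command = bash(shlex.join([
    "ffmpeg", "-loop", "1", "-i", image, "-i", audio,
    "-c:v", "libx264", "-pix_fmt", "yuv420p", "-c:a", "aac",
    "-shortest", "video.mp4",
]))
status = post_media("video.mp4")
print(calls)   # ['generate_image', 'text_to_speech', 'bash', 'post_media']
print(status)  # posted video.mp4
```

There is no dedicated video tool here: a different style of video only needs a different command passed to bash.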

This tool set supports both hands-off and collaborative interactions. A user might request "Create and post a video on Python programming," and the agent handles every step automatically. Alternatively, the user can take part along the way:

[Figure: Two Marketing Agent chats. One reply is "OK, I will create and post the video"; the other is "Sure! Does this one work?" with an image.]

The user might say, "I want you to make a video on Python, but first I want to pick out an initial image for the video." The agent can generate a sample image, show it to the user, and proceed with video creation once the user approves it.
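That back-and-forth could be traced roughly as follows. The `generate_image` stub, `pick_initial_image`, the attempt limit, and the scripted user replies are all hypothetical; in a real agent, Claude would pause and ask as part of the conversation, with no approval function written in advance.

```python
from typing import Callable, Optional

drafts: list[str] = []  # hypothetical record of generated images


def generate_image(prompt: str) -> str:
    """Stub with an assumed signature: returns a new file name each call."""
    drafts.append(f"draft_{len(drafts) + 1}.png")
    return drafts[-1]


def pick_initial_image(
    prompt: str,
    user_approves: Callable[[str], bool],
    max_attempts: int = 3,  # assumption: give up after a few tries
) -> Optional[str]:
    """Hypothetical stand-in for Claude showing drafts until one is accepted."""
    for _ in range(max_attempts):
        image = generate_image(prompt)
        if user_approves(image):
            return image
    return None


replies = iter([False, True])  # scripted user: rejects one draft, accepts the next
chosen = pick_initial_image("Python video cover", lambda image: next(replies))
# Video creation starts only once an image has been approved.
next_step = f"create video from {chosen}" if chosen else "ask for more direction"
print(next_step)  # create video from draft_2.png
```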

This flexibility comes from choosing the right level of abstraction for your tools. Each tool should be general enough to be useful in multiple contexts, yet specific enough to accomplish meaningful work when combined with others.