When building applications with Claude, you'll often encounter tasks that can't be completed in a single request. This is where workflows and agents come in: both are strategies for handling complex, multi-step processes.

You've actually been using these concepts throughout this course. Remember when we used tools and let Claude figure out how to complete tasks? That was an agent in action.

Choosing Between Workflows and Agents

[Figure: Side-by-side definitions of workflows and agents, and when to use each.]

The decision comes down to how well you understand the task:

  • Use workflows when you can picture the exact flow or steps that Claude should go through to solve a problem, or when your app's UX constrains users to a set of tasks
  • Use agents when you're not sure exactly what task or task parameters you'll give to Claude

A workflow is a series of calls to Claude that solves a specific problem through steps you define in advance. An agent gives Claude a goal and a set of tools, and Claude decides how to use those tools to reach the goal.
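The difference is easiest to see in who controls the sequence of steps. Here's a minimal sketch, assuming two hypothetical stand-ins for Claude: `ask` (prompt in, text out) and `decide` (history in, next action out). These names, the summarize-then-translate task, the `word_count` tool, and the step limit are all made up for illustration and are not part of any SDK.

```python
from typing import Callable

History = list[tuple[str, str]]


def run_workflow(ask: Callable[[str], str], text: str) -> str:
    """Workflow: our code fixes the steps and their order."""
    summary = ask(f"Summarize: {text}")            # always step 1
    return ask(f"Translate to French: {summary}")  # always step 2


def run_agent(
    decide: Callable[[History], tuple[str, str]],
    tools: dict[str, Callable[[str], str]],
    goal: str,
    max_steps: int = 10,  # assumed safety limit
) -> str:
    """Agent: the model picks the next tool, or decides it is finished."""
    history: History = [("goal", goal)]
    for _ in range(max_steps):
        action, arg = decide(history)
        if action == "finish":
            return arg
        # Run the chosen tool and record its result for the next decision.
        history.append((action, tools[action](arg)))
    raise RuntimeError("Agent did not finish within max_steps")


# Hypothetical fakes so the sketch runs without calling a real model.
def fake_ask(prompt: str) -> str:
    return f"<{prompt}>"


def fake_decide(history: History) -> tuple[str, str]:
    if len(history) == 1:  # only the goal so far, so call a tool
        return ("word_count", history[0][1])
    return ("finish", f"{history[-1][1]} words")


demo_tools = {"word_count": lambda s: str(len(s.split()))}

print(run_workflow(fake_ask, "notes"))
# <Translate to French: <Summarize: notes>>
print(run_agent(fake_decide, demo_tools, "count these four words"))
# 4 words
```

In `run_workflow` you can read every step straight from the code. In `run_agent` the code only supplies the loop and the tools, so the path depends on what the model chooses at run time.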

A Real-World Workflow Example

[Figure: Mock "Image to CAD" web page with a drag-and-drop box and a photo of a metal bracket turned into a 3D model.]

Let's look at a practical example: building an "Image to CAD" application. Users drag and drop an image of a metal part, and the app creates a STEP file (an industry standard for 3D models).

[Figure: The four Image to CAD workflow steps: feed the image to Claude, model it with CadQuery, render it, then grade it and loop back to fix issues.]

Here's how we might break this down into workflow steps:

  1. Feed the image into Claude, asking it to describe the object in detail
  2. Based on the description, ask Claude to use the CadQuery library to model the object
  3. Create a rendering of the 3D model
  4. Ask Claude to grade the rendering against the original image. If it finds issues, feed them back into the modeling step, then render and grade again

This scenario is a great fit for a workflow: we know what needs to happen when a user supplies an image file, so we can write it all out in code as a predefined series of steps.
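The four steps might be wired together roughly like this. It's a sketch of the control flow only: `CadSteps`, its four callables, and the three-round limit are hypothetical names and choices, and the fakes at the bottom replace the real Claude calls and CadQuery rendering so the example runs on its own.

```python
from dataclasses import dataclass
from typing import Callable, Optional


@dataclass
class CadSteps:
    """Hypothetical bundle of the four steps; you would supply real versions."""
    describe: Callable[[bytes], str]  # image -> text description
    # (description, previous script, feedback) -> CadQuery script
    write_script: Callable[[str, Optional[str], Optional[str]], str]
    render: Callable[[str], bytes]  # script -> rendered image
    # (original image, rendering) -> feedback, or None if they match
    grade: Callable[[bytes, bytes], Optional[str]]


def image_to_cad(image: bytes, steps: CadSteps, max_rounds: int = 3) -> str:
    description = steps.describe(image)  # Step 1 runs once
    script: Optional[str] = None
    feedback: Optional[str] = None
    for _ in range(max_rounds):  # assumed cap on retries
        script = steps.write_script(description, script, feedback)  # Step 2
        rendering = steps.render(script)                            # Step 3
        feedback = steps.grade(image, rendering)                    # Step 4
        if feedback is None:
            return script
    raise RuntimeError(f"Model still rejected: {feedback}")


# Hypothetical fakes: the first attempt forgets a hole, the retry adds it.
fake_steps = CadSteps(
    describe=lambda img: "a flat plate with one hole",
    write_script=lambda desc, prev, fb: "plate" if fb is None else f"{prev} + hole",
    render=lambda script: script.encode(),
    grade=lambda img, out: None if b"hole" in out else "missing the hole",
)

print(image_to_cad(b"photo", fake_steps))
# plate + hole
```

Passing the previous script along with the feedback lets Claude revise its last attempt instead of starting from scratch. In a real version, `render` would execute model-written code, so you would likely want to run it in a sandbox, and the accepted model would then be exported as a STEP file.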

The Evaluator-Optimizer Pattern

[Figure: Evaluator-optimizer workflow, in which a Producer and a Grader trade submissions and feedback until the output is accepted.]

The CAD example demonstrates a common workflow pattern called the evaluator-optimizer:

  • Producer: Takes input and creates output (here, Claude modeling the part with CadQuery, plus the rendering step)
  • Grader: Evaluates the output against criteria (here, Claude comparing the rendering to the original image)
  • Feedback loop: If the grader rejects the output, feedback goes back to the producer for improvement
  • Acceptance: The cycle continues until the grader accepts the output
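Stripped of the CAD details, the pattern reduces to one reusable loop. The following is a minimal sketch, assuming the producer and grader are plain functions; in practice each would usually wrap a call to Claude. The names `Grade`, `Result`, and `evaluator_optimizer`, the `max_rounds` limit, and the slogan example are all assumptions for illustration.

```python
from dataclasses import dataclass
from typing import Callable, Optional


@dataclass
class Grade:
    accepted: bool
    feedback: str = ""


@dataclass
class Result:
    output: str
    accepted: bool
    rounds: int


def evaluator_optimizer(
    task: str,
    produce: Callable[[str, Optional[str], str], str],
    grade: Callable[[str], Grade],
    max_rounds: int = 5,  # assumed cap so a strict grader cannot loop forever
) -> Result:
    output: Optional[str] = None
    feedback = ""
    for round_number in range(1, max_rounds + 1):
        output = produce(task, output, feedback)  # Producer
        verdict = grade(output)                   # Grader
        if verdict.accepted:                      # Acceptance
            return Result(output, True, round_number)
        feedback = verdict.feedback               # Feedback loop
    # Out of rounds: return the last attempt, flagged as not accepted.
    return Result(output or "", False, max_rounds)


# Hypothetical producer: starts with the task text, drops a word on each retry.
def shorten(task: str, previous: Optional[str], feedback: str) -> str:
    if previous is None:
        return task
    return " ".join(previous.split()[:-1])


# Hypothetical grader: accepts slogans of three words or fewer.
def at_most_three_words(output: str) -> Grade:
    if len(output.split()) <= 3:
        return Grade(True)
    return Grade(False, "Too long, use three words or fewer")


result = evaluator_optimizer(
    "fast simple reliable CAD tools", shorten, at_most_three_words
)
print(result)
# Result(output='fast simple reliable', accepted=True, rounds=3)
```

The round limit is worth keeping even though the pattern says to continue until acceptance: every extra round means more requests, and nothing guarantees the grader will ever be satisfied. Returning an `accepted` flag lets the caller decide what to do with a best-effort result.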

Why Learn Workflow Patterns?

Learning to recognize workflow patterns gives you a set of repeatable recipes for implementing your own features. The evaluator-optimizer is one pattern that has worked well for other engineers, so consider using it in your own applications!

Remember, workflows don't implement themselves. You still need to write the actual code. But starting from a proven pattern can save you significant time and help you avoid pitfalls that others have already run into.