Being clear and direct

Lesson 17 · 2 min

The first line of your prompt is the most important part of your request. It sets the stage for everything that follows, and getting it right can dramatically improve your results.

Being Clear and Direct

When crafting that first line, focus on two key principles: clarity and directness. Use simple language that leaves no ambiguity about what you want Claude to do.

[Figure: side-by-side rules for clear prompts and direct prompts, each with a weak prompt and a better one, described below.]

Clear Communication

Being "clear" means:

  • Using simple language that anyone can understand
  • Stating exactly what you want without beating around the bush
  • Leading with a straightforward statement of Claude's task

Instead of writing something vague like "I need to know about those things people put on their roofs that use sun - those solar panel things, I think they're called," be direct and write: "Write three paragraphs about how solar panels work."
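One rough way to catch vague openings before you send them is to scan the first line for filler. Here is a minimal sketch, assuming a hypothetical helper named find_filler and a hand-picked phrase list that is illustrative rather than complete. The two prompts are the solar panel examples.

```python
# Assumption: this filler list is illustrative, not an official or complete one.
FILLER_PHRASES = ["i need to know", "i think", "those things", "kind of", "maybe"]


def find_filler(prompt: str) -> list[str]:
    """Hypothetical helper: return filler phrases found in the prompt's first line."""
    lines = prompt.strip().splitlines()
    first_line = lines[0].lower() if lines else ""
    # Plain substring matching: simple, but it can misfire inside longer words.
    return [phrase for phrase in FILLER_PHRASES if phrase in first_line]


vague = (
    "I need to know about those things people put on their roofs that use sun"
    " - those solar panel things, I think they're called"
)
clear = "Write three paragraphs about how solar panels work."

print(find_filler(vague))  # ['i need to know', 'i think', 'those things']
print(find_filler(clear))  # []
```

An empty result doesn't prove a prompt is clear; it only means none of the listed phrases showed up in the first line.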

Direct Instructions

Being "direct" is about how you structure your request:

  • Use instructions, not questions
  • Start with direct action verbs like "Write," "Create," or "Generate"

Rather than asking "I was reading about renewable energy and geothermal energy sounds neat. What countries use it?" try: "Identify three countries that use geothermal energy. Include generation stats for each."
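Both rules are mechanical enough to check in code. This is a minimal sketch, assuming a hypothetical helper named directness_issues and a small set of action verbs: "write," "create," "generate," and "identify" come from this lesson, while "list" and "summarize" are added for illustration.

```python
# Assumption: "list" and "summarize" are illustrative additions to the lesson's verbs.
ACTION_VERBS = {"write", "create", "generate", "identify", "list", "summarize"}


def directness_issues(prompt: str) -> list[str]:
    """Hypothetical helper: check the first line against the two directness rules."""
    lines = prompt.strip().splitlines()
    first_line = lines[0].strip() if lines else ""
    issues = []

    # Rule 1: use instructions, not questions (approximated by a trailing "?").
    if first_line.endswith("?"):
        issues.append("ends with a question")

    # Rule 2: start with an action verb, ignoring case and surrounding punctuation.
    words = first_line.split()
    first_word = words[0].strip(".,:;!?\"'").lower() if words else ""
    if first_word not in ACTION_VERBS:
        issues.append("does not start with an action verb")

    return issues


weak = (
    "I was reading about renewable energy and geothermal energy sounds neat."
    " What countries use it?"
)
strong = (
    "Identify three countries that use geothermal energy."
    " Include generation stats for each."
)

print(directness_issues(weak))    # ['ends with a question', 'does not start with an action verb']
print(directness_issues(strong))  # []
```

You would likely extend the verb set to match the kinds of tasks you prompt for.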

Putting It Into Practice

Let's see this technique in action. We start with a weak prompt that simply asks "What should this person eat?" and apply the clear and direct approach.

The improved version becomes: "Generate a one-day meal plan for an athlete that meets their dietary restrictions."

This revision immediately tells Claude:

  • What action to take (generate)
  • What to create (a meal plan)
  • Key constraints (one day, for an athlete, meeting dietary restrictions)
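If you assemble prompts in code, you can make those three parts explicit so none of them gets dropped. Below is a minimal sketch; the build_prompt function, its parameter names, and the "vegetarian" detail are hypothetical choices for illustration.

```python
def build_prompt(action: str, deliverable: str, duration: str,
                 audience: str, requirement: str, details: str = "") -> str:
    """Hypothetical helper: put the action, deliverable, and constraints on line one."""
    # Assumption: the article "a" fits whatever duration text is passed in.
    opening = (
        f"{action.capitalize()} a {duration} {deliverable} "
        f"for {audience} that {requirement}."
    )
    # Supporting details go after the opening line, separated by a blank line.
    return f"{opening}\n\n{details}" if details else opening


prompt = build_prompt(
    action="generate",                                # what action to take
    deliverable="meal plan",                          # what to create
    duration="one-day",                               # constraint
    audience="an athlete",                            # constraint
    requirement="meets their dietary restrictions",   # constraint
    details="Dietary restrictions: vegetarian",       # hypothetical example input
)

print(prompt.splitlines()[0])
# Generate a one-day meal plan for an athlete that meets their dietary restrictions.
```

Keeping the details below the opening line means the task statement is always the first thing Claude reads.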

Results Matter

This simple change can make a significant difference in output quality. In our example, the evaluation score jumped from 2.32 to 3.92, a substantial improvement from restructuring the opening line alone.
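To put that jump in perspective, you can express it as both an absolute and a relative gain. A minimal sketch using the two reported scores, with a hypothetical helper named improvement; the relative figure assumes it makes sense to treat the scores as proportional quantities.

```python
def improvement(before: float, after: float) -> tuple[float, float]:
    """Hypothetical helper: return (absolute gain, gain relative to the baseline)."""
    gain = after - before
    # Assumption: the baseline is nonzero and scores can be compared as ratios.
    return gain, gain / before


absolute, relative = improvement(2.32, 3.92)
print(f"+{absolute:.2f} points ({relative:.0%})")  # +1.60 points (69%)
```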

The key takeaway: open with a clear, direct statement that uses an action verb and explicitly defines the task. This sets Claude up for success and gives you better results from the start.