When working with Claude, one of the most effective ways to improve your results is to be specific about what you want. Instead of leaving everything up to the model's interpretation, you can provide clear guidelines or steps that direct Claude toward the kind of output you're looking for.

Think about it this way: if you ask Claude to "write a short story about a character who discovers a hidden talent," Claude could go in countless directions. The story might be 200 words or 2,000 words. It might have one character or five. It might focus on comedy or drama. Without guidance, you're rolling the dice on what you'll get.

[Figure: The same short story prompt labeled "Not Great" beside a "Better!" version that adds three numbered guidelines.]

Two Types of Guidelines

There are two main approaches to being specific in your prompts, and you'll often see them used together in professional applications.

Quality Guidelines

The first type lists the qualities your output should have. These guidelines control attributes like:

  • Length constraints (keep under 1,000 words)
  • Structural requirements (include a clear action that reveals the character's talent)
  • Content specifications (include at least one supporting character)
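
These three guidelines can be attached to the story prompt in code. Here is a minimal sketch, assuming you assemble prompts as plain Python strings. The helpers build_prompt and within_word_limit are hypothetical names for illustration, and counting words by splitting on whitespace is a simplifying assumption.

```python
def build_prompt(task: str, guidelines: list[str]) -> str:
    """Hypothetical helper: append a numbered list of guidelines to a task."""
    numbered = "\n".join(
        f"{i}. {item}" for i, item in enumerate(guidelines, start=1)
    )
    return f"{task}\n\nGuidelines:\n{numbered}"


def within_word_limit(text: str, limit: int = 1000) -> bool:
    """Hypothetical helper: True if the text has fewer than `limit` words."""
    # Assumption: a "word" is any whitespace-separated chunk of text.
    return len(text.split()) < limit


story_prompt = build_prompt(
    "Write a short story about a character who discovers a hidden talent.",
    [
        "Keep the story under 1,000 words",
        "Include a clear action that reveals the character's talent",
        "Include at least one supporting character",
    ],
)
print(story_prompt)
```

A concrete guideline is also easier to verify: you could pass Claude's response to within_word_limit to check whether it met the length constraint.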

Process Steps

The second type gives the model specific steps to follow. This prompts Claude to weigh different options before it writes the final response, rather than committing to its first idea. For example:

  1. Brainstorm 3 talents that would create dramatic tension
  2. Pick the most interesting talent
  3. Outline a pivotal scene that reveals the talent
  4. Brainstorm 3 supporting character types that could increase the impact of this discovery
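
One way to turn these steps into a prompt might look like the sketch below. The function name build_process_prompt is hypothetical, and both the "Follow these steps:" header and the closing instruction are assumed wording rather than part of the original list.

```python
def build_process_prompt(task: str, steps: list[str], closing: str) -> str:
    """Hypothetical helper: task, then ordered steps, then a closing instruction."""
    numbered = "\n".join(f"{i}. {step}" for i, step in enumerate(steps, start=1))
    # Assumption: the "Follow these steps:" wording is illustrative.
    return f"{task}\n\nFollow these steps:\n{numbered}\n\n{closing}"


process_prompt = build_process_prompt(
    task="Write a short story about a character who discovers a hidden talent.",
    steps=[
        "Brainstorm 3 talents that would create dramatic tension",
        "Pick the most interesting talent",
        "Outline a pivotal scene that reveals the talent",
        "Brainstorm 3 supporting character types that could increase "
        "the impact of this discovery",
    ],
    # Assumption: remind Claude that the planning should end in a finished story.
    closing="After completing these steps, write the story.",
)
print(process_prompt)
```

Order matters here because each step builds on the previous one: Claude can't pick the most interesting talent until it has brainstormed some candidates.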

[Figure: The same short story prompt twice, once with a list of qualities the output should have and once with four steps to follow.]

Real-World Results

The impact of being specific can be dramatic. When testing a meal-planning prompt, adding guidelines raised the evaluation score from 3.92 to 7.86, just over double the original score. Here's the prompt with the guidelines added:

Generate a one-day meal plan for an athlete that meets their dietary restrictions.

- Height: {prompt_inputs["height"]}
- Weight: {prompt_inputs["weight"]}
- Goal: {prompt_inputs["goal"]}
- Dietary restrictions: {prompt_inputs["restrictions"]}

Guidelines:
1. Include accurate daily calorie amount
2. Show protein, fat, and carb amounts
3. Specify when to eat each meal
4. Use only foods that fit restrictions
5. List all portion sizes in grams
6. Keep budget-friendly if mentioned
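
The curly-brace placeholders suggest this template is a Python f-string filled in from a prompt_inputs dictionary. A minimal sketch under that assumption follows; the function name meal_plan_prompt and the sample athlete values are hypothetical.

```python
def meal_plan_prompt(prompt_inputs: dict[str, str]) -> str:
    """Hypothetical wrapper: fill the meal plan template with one athlete's details."""
    # The template lines are left unindented so no stray spaces reach the prompt.
    return f"""Generate a one-day meal plan for an athlete that meets their dietary restrictions.

- Height: {prompt_inputs["height"]}
- Weight: {prompt_inputs["weight"]}
- Goal: {prompt_inputs["goal"]}
- Dietary restrictions: {prompt_inputs["restrictions"]}

Guidelines:
1. Include accurate daily calorie amount
2. Show protein, fat, and carb amounts
3. Specify when to eat each meal
4. Use only foods that fit restrictions
5. List all portion sizes in grams
6. Keep budget-friendly if mentioned
"""


# Hypothetical sample inputs, for illustration only.
sample_inputs = {
    "height": "180 cm",
    "weight": "75 kg",
    "goal": "build muscle",
    "restrictions": "vegetarian",
}
prompt = meal_plan_prompt(sample_inputs)
print(prompt)
```

Because the guidelines stay fixed while only the inputs change, every athlete's plan is held to the same set of requirements.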

When to Use Each Approach

Quality guidelines work well for almost any prompt you write. They're your baseline for ensuring consistent, useful output.

Process steps are particularly valuable when you're dealing with:

  • Troubleshooting complex problems
  • Decision-making scenarios
  • Critical thinking tasks
  • Situations where you want Claude to consider multiple perspectives

For example, if you're asking Claude to analyze why a sales team's performance dropped 30% last quarter, you can add steps that direct it to examine market conditions, individual performance, organizational changes, and customer feedback. Without that direction, it might settle on one explanation and leave the other areas unexplored.

[Figure: An example prompt asking for a one-page decision report on a sales team's 30% drop, with five numbered steps to follow.]
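
As a rough sketch of how both approaches can work together, the code below turns each of the four areas into a process step and adds quality guidelines as a baseline. It is not the exact prompt pictured: the helper names, the step wording, the final recommendation step, and the second guideline are all assumptions.

```python
def numbered(items: list[str]) -> str:
    """Hypothetical helper: format items as a numbered list."""
    return "\n".join(f"{i}. {item}" for i, item in enumerate(items, start=1))


def decision_report_prompt(drop_pct: int, areas: list[str]) -> str:
    """Hypothetical helper: combine process steps with quality guidelines."""
    # One step per area, so each perspective is explicitly requested.
    steps = [f"Assess how {area} may have contributed to the drop" for area in areas]
    # Assumption: finish with a step that pulls the findings together.
    steps.append("Weigh the findings and recommend a course of action")

    guidelines = [
        "Keep the report to one page",
        "Separate evidence from speculation",  # Assumption: illustrative guideline.
    ]
    return (
        f"Write a decision report on why the sales team's performance "
        f"dropped {drop_pct}% last quarter.\n\n"
        f"Follow these steps:\n{numbered(steps)}\n\n"
        f"Guidelines:\n{numbered(guidelines)}"
    )


report_prompt = decision_report_prompt(
    30,
    [
        "market conditions",
        "individual performance",
        "organizational changes",
        "customer feedback",
    ],
)
print(report_prompt)
```

The steps shape how Claude works through the problem, while the guidelines shape what the finished report looks like.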

The key point is that Claude works better when you give it clear instructions about both what you want and how to get there. Being specific isn't about micromanaging the AI; it's about setting up the conditions for success.