When building a RAG pipeline, you'll quickly discover that semantic search alone doesn't always return the best results. Some queries depend on exact term matches, which semantic search can miss. The solution is to pair semantic search with lexical search, implemented here with an algorithm called BM25.

The Problem with Semantic Search Alone

Let's say you're searching a document for a specific incident ID like "INC-2023-Q4-011". Even though this exact term appears multiple times in the relevant sections, semantic search might return sections that are close in meaning to the query but never mention the ID.

Figure: For this query we want the Cybersecurity and Software Engineering sections, but semantic search returned Cybersecurity and Financial Analysis.

This happens because semantic search compares embeddings, which capture overall meaning rather than exact strings. An identifier carries little meaning on its own, so when you need precise term matching, you need a different approach.
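
One way to spot this failure is to check which retrieved chunks lack the literal term. This is a minimal sketch; the helper missing_exact_term, the "title" field, and the chunk text are hypothetical and only mirror the situation described above.

```python
def missing_exact_term(term: str, results: list[dict]) -> list[str]:
    """Return the titles of results whose content lacks the literal term."""
    needle = term.lower()
    return [r["title"] for r in results if needle not in r["content"].lower()]


# Hypothetical semantic search results; the chunk text is invented.
semantic_results = [
    {"title": "Cybersecurity", "content": "The team contained INC-2023-Q4-011."},
    {"title": "Financial Analysis", "content": "This section reviews Q4 2023 spending."},
]

misses = missing_exact_term("INC-2023-Q4-011", semantic_results)
print(misses)  # ['Financial Analysis']
```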

Hybrid Search Strategy

The solution is to run two searches in parallel and merge the results:

Figure: The user question about INC-2023-Q4-011 runs through semantic and lexical search in parallel, then their results merge.

  • Semantic Search - Uses embeddings and vector databases for meaning-based matching
  • Lexical Search - Uses classic text search for exact term matching
  • Merge Results - Combines both result sets for better coverage
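
The three parts above could be wired together roughly as follows. This is a sketch: semantic_search and lexical_search are hypothetical stubs that return fixed section names, and the merge is assumed to be a plain de-duplicated union.

```python
from concurrent.futures import ThreadPoolExecutor


def semantic_search(query: str, k: int) -> list[str]:
    # Hypothetical stub: a real version would query a vector database.
    return ["Cybersecurity", "Financial Analysis"][:k]


def lexical_search(query: str, k: int) -> list[str]:
    # Hypothetical stub: a real version would match exact terms.
    return ["Software Engineering", "Cybersecurity"][:k]


def hybrid_search(query: str, k: int) -> list[str]:
    # Submit both searches so they can run concurrently.
    with ThreadPoolExecutor(max_workers=2) as pool:
        semantic = pool.submit(semantic_search, query, k)
        lexical = pool.submit(lexical_search, query, k)
        combined = semantic.result() + lexical.result()
    # dict.fromkeys drops duplicates while keeping first-seen order.
    return list(dict.fromkeys(combined))


merged = hybrid_search("What happened with INC-2023-Q4-011?", 2)
print(merged)  # ['Cybersecurity', 'Financial Analysis', 'Software Engineering']
```

The union improves coverage, since Software Engineering now appears, but it does not rank the two lists against each other.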

How BM25 Works

BM25 (Best Match 25) is a popular algorithm for lexical search in RAG pipelines. Here's how it processes a search query:

Figure: BM25 on the query "a INC-2023-Q4-011". The term "a" has frequency 5 and low importance; "INC-2023-Q4-011" has frequency 1 and high importance.

The algorithm follows these key steps:

  1. Tokenize the query - Break the user's question into individual terms
  2. Count term frequency - See how often each term appears across all documents
  3. Weight terms by rarity - Terms used less frequently get higher importance scores
  4. Find best matches - Return chunks that contain more instances of the higher-weighted terms
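
The steps above can be written as a single scoring formula. This is one common form of BM25, and implementations vary, especially in the IDF term. The symbols are introduced here for illustration: Q is the query, D is a chunk, f(q, D) is the count of term q in D, |D| is the chunk length in tokens, avgdl is the average chunk length, N is the number of chunks, and n(q) is the number of chunks containing q.

$$
\mathrm{score}(D, Q) = \sum_{q \in Q} \mathrm{IDF}(q) \cdot \frac{f(q, D)\,(k_1 + 1)}{f(q, D) + k_1 \left(1 - b + b \cdot \frac{|D|}{\mathrm{avgdl}}\right)}
$$

$$
\mathrm{IDF}(q) = \ln\left(\frac{N - n(q) + 0.5}{n(q) + 0.5} + 1\right)
$$

The IDF factor rewards rarity, k_1 controls how quickly repeated occurrences stop adding to the score, and b controls how strongly long chunks are penalized. Values of k_1 between 1.2 and 2.0 with b = 0.75 are common starting points.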

The key insight is that rare terms like "INC-2023-Q4-011" are much more important for search than common words like "a" or "the".
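
To put numbers on that gap, the sketch below computes an inverse document frequency (IDF) weight for each term. It assumes a hypothetical collection of five chunks, reads the frequencies 5 and 1 from the earlier example as "number of chunks containing the term", and uses one common IDF variant.

```python
import math


def idf(total_chunks: int, chunks_with_term: int) -> float:
    """One common BM25 IDF variant; the +1 keeps the weight positive."""
    ratio = (total_chunks - chunks_with_term + 0.5) / (chunks_with_term + 0.5)
    return math.log(ratio + 1)


# Assumption: five chunks in total, "a" in all five, the ID in only one.
common_weight = idf(5, 5)
rare_weight = idf(5, 1)

print(round(common_weight, 3))  # 0.087
print(round(rare_weight, 3))  # 1.386
```

Under these assumptions, one match on the incident ID is worth roughly sixteen matches on words as common as "a".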

Here's how to set up a BM25 search system:

python
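# Assumes BM25Index is already defined and chunks is a list of text chunks

# Create an empty BM25 store
store = BM25Index()

# Add each chunk to the store as a document
for chunk in chunks:
    store.add_document({"content": chunk})

# Search the store, asking for the top 3 results
results = store.search("What happened with INC-2023-Q4-011?", 3)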
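
The snippet above uses BM25Index without showing its internals. Below is a minimal sketch of what such a class could look like, not the actual implementation. The tokenizer, the k1 and b defaults, the IDF variant, the (document, score) return format, and the sample chunks are all assumptions.

```python
import math
import re
from collections import Counter


def tokenize(text: str) -> list[str]:
    # Assumed tokenizer: lowercase, and keep hyphenated IDs as one token.
    return re.findall(r"[a-z0-9]+(?:-[a-z0-9]+)*", text.lower())


class BM25Index:
    """Hypothetical BM25 index with add_document() and search()."""

    def __init__(self, k1: float = 1.5, b: float = 0.75):  # assumed defaults
        self.k1 = k1
        self.b = b
        self.documents: list[dict] = []
        self.term_counts: list[Counter] = []  # term counts per document
        self.doc_freq: Counter = Counter()  # documents containing each term

    def add_document(self, document: dict) -> None:
        counts = Counter(tokenize(document["content"]))
        self.documents.append(document)
        self.term_counts.append(counts)
        self.doc_freq.update(counts.keys())

    def search(self, query: str, k: int) -> list[tuple[dict, float]]:
        n = len(self.documents)
        if n == 0:
            return []
        lengths = [sum(counts.values()) for counts in self.term_counts]
        avg_len = sum(lengths) / n
        terms = tokenize(query)

        scored = []
        for doc, counts, length in zip(self.documents, self.term_counts, lengths):
            score = 0.0
            for term in terms:
                tf = counts[term]
                if tf == 0:
                    continue
                df = self.doc_freq[term]
                # Rarer terms get a larger weight.
                idf = math.log((n - df + 0.5) / (df + 0.5) + 1)
                # Longer documents get a larger denominator.
                norm = self.k1 * (1 - self.b + self.b * length / avg_len)
                score += idf * tf * (self.k1 + 1) / (tf + norm)
            if score > 0:
                scored.append((doc, score))

        scored.sort(key=lambda pair: pair[1], reverse=True)
        return scored[:k]


# Hypothetical chunks, invented for illustration.
chunks = [
    "Cybersecurity: the team contained INC-2023-Q4-011 within a day.",
    "Software Engineering: a patch fixed the bug behind INC-2023-Q4-011.",
    "Financial Analysis: this section reviews Q4 2023 spending.",
]

store = BM25Index()
for chunk in chunks:
    store.add_document({"content": chunk})

results = store.search("What happened with INC-2023-Q4-011?", 3)
for doc, score in results:
    print(round(score, 3), doc["content"])
```

The tokenizer matters here. If it split on hyphens, the ID would break into "inc", "2023", "q4", and "011", and the Financial Analysis chunk would start matching on "q4" and "2023".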

The BM25 implementation exposes the same API as your semantic search system: both have add_document() and search() methods, which makes them easy to use together.
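
A shared API means calling code doesn't need to know which kind of index it is talking to. One way to express that is sketched below; SearchIndex, SubstringIndex, and load_chunks are hypothetical, and SubstringIndex is only a simple stand-in for a real index.

```python
from typing import Protocol


class SearchIndex(Protocol):
    """Description of the shared interface."""

    def add_document(self, document: dict) -> None: ...

    def search(self, query: str, k: int): ...


class SubstringIndex:
    """Hypothetical stand-in that matches the query as a plain substring."""

    def __init__(self) -> None:
        self.documents: list[dict] = []

    def add_document(self, document: dict) -> None:
        self.documents.append(document)

    def search(self, query: str, k: int):
        return [d for d in self.documents if query in d["content"]][:k]


def load_chunks(indexes: list[SearchIndex], chunks: list[str]) -> None:
    # The same call works for any index that follows the interface.
    for index in indexes:
        for chunk in chunks:
            index.add_document({"content": chunk})


indexes = [SubstringIndex(), SubstringIndex()]
load_chunks(indexes, ["Notes on INC-2023-Q4-011", "Notes on spending"])
hit_counts = [len(index.search("INC-2023-Q4-011", 3)) for index in indexes]
print(hit_counts)  # [1, 1]
```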

Better Search Results

When you take the query that failed with semantic search alone and run it through BM25, you get much better results. Instead of returning irrelevant sections, BM25 prioritizes the sections that contain your specific search terms.

The algorithm treats "INC-2023-Q4-011" as a rare, important term and ranks chunks containing it much higher than chunks that share only common words with the query.
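
The effect of rarity weighting is easiest to see next to a naive word-overlap count. This sketch uses invented chunks and keeps only the IDF part of BM25, leaving out term frequency and length normalization.

```python
import math

# Hypothetical, already lowercased chunks.
chunks = [
    "what happened with the budget",
    "inc-2023-q4-011 was resolved",
    "what happened with hiring",
    "what happened with the audit",
]
query_terms = {"what", "happened", "with", "inc-2023-q4-011"}


def idf(term: str) -> float:
    # One common BM25 IDF variant, based on how many chunks contain the term.
    df = sum(term in chunk.split() for chunk in chunks)
    return math.log((len(chunks) - df + 0.5) / (df + 0.5) + 1)


def overlap_score(chunk: str) -> int:
    # Every shared word counts the same.
    return len(query_terms & set(chunk.split()))


def weighted_score(chunk: str) -> float:
    # Each shared word counts according to its rarity.
    return sum(idf(term) for term in query_terms & set(chunk.split()))


best_by_overlap = max(chunks, key=overlap_score)
best_by_rarity = max(chunks, key=weighted_score)
print(best_by_overlap)  # what happened with the budget
print(best_by_rarity)  # inc-2023-q4-011 was resolved
```

Plain overlap favors a chunk that shares three common words, while the weighted score favors the chunk with the ID. The size of that margin depends on how common the other query words are in your collection.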

Next Steps

Now that semantic and lexical search both work independently, the next step is merging their results. This hybrid approach combines the contextual understanding of semantic search with the exact term matching of lexical search.

Because both search systems share the same API, it is straightforward to query them in parallel and combine their results into a single, more comprehensive result set.
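
BM25 scores and embedding similarity scores are on different scales, so adding them directly is unreliable. One option, chosen here as an assumption, is reciprocal rank fusion, which uses only each result's position in its list. The function name, the constant of 60 (a common default), and the two rankings are illustrative.

```python
from collections import defaultdict


def reciprocal_rank_fusion(rankings: list[list[str]], c: int = 60) -> list[str]:
    """Merge ranked lists; each appearance adds 1 / (c + rank) to the score."""
    scores: defaultdict[str, float] = defaultdict(float)
    for ranking in rankings:
        for rank, item in enumerate(ranking, start=1):
            scores[item] += 1 / (c + rank)
    # Highest combined score first.
    return sorted(scores, key=lambda item: scores[item], reverse=True)


# Hypothetical rankings from each search system, best result first.
semantic = ["Cybersecurity", "Financial Analysis"]
lexical = ["Software Engineering", "Cybersecurity"]

fused = reciprocal_rank_fusion([semantic, lexical])
print(fused)  # ['Cybersecurity', 'Software Engineering', 'Financial Analysis']
```

Cybersecurity comes first because both systems returned it, and Software Engineering beats Financial Analysis because it ranked higher in its own list.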