Chaining might seem obvious at first, but it's one of the most useful workflow patterns you'll encounter when working with Claude. It's especially valuable when a task is complex or when Claude isn't consistently following all your constraints.

What is Chaining?

A chaining workflow breaks one large task into smaller, sequential subtasks. Instead of asking Claude to handle everything at once, you split the work across multiple focused requests, with the output of each step becoming the input to the next.

Timeline of six ordered steps to create and post a video to social media, three of them using Claude, listed below.

Here's a practical example: imagine building a social media marketing tool that creates and posts videos. Rather than writing one massive prompt, you could chain these steps together:

  • Find related trending topics on Twitter
  • Select the most interesting topic (using Claude)
  • Research the topic (using Claude)
  • Write a script for a short format video (using Claude)
  • Use an AI avatar and text-to-speech to create a video
  • Post the video to social media
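
The six steps above can be sketched as a single function in which each result feeds the next step. This is a minimal sketch under a few assumptions: `ask` stands in for any function that sends one prompt to Claude and returns the reply text, while `make_video_post`, `find_trends`, `render_video`, `post_video`, and the prompt wording are all hypothetical.

```python
from typing import Callable, List


def make_video_post(
    ask: Callable[[str], str],             # assumption: one prompt in, Claude's reply out
    find_trends: Callable[[], List[str]],  # hypothetical: fetches trending topics
    render_video: Callable[[str], str],    # hypothetical: script -> video file path
    post_video: Callable[[str], str],      # hypothetical: video file path -> post ID
) -> str:
    """Run the six steps in order; each step consumes the previous result."""
    # Step 1 (no LLM): gather candidate topics.
    topics = find_trends()

    # Step 2 (Claude): choose a single topic. The prompt wording is illustrative.
    topic = ask(
        "Pick the most interesting topic from this list. "
        "Reply with the topic only.\n" + "\n".join(topics)
    ).strip()

    # Step 3 (Claude): research only the chosen topic.
    notes = ask(f"Research this topic and summarize the key points: {topic}")

    # Step 4 (Claude): write the script from the research notes.
    script = ask(f"Write a short format video script based on these notes:\n{notes}")

    # Steps 5 and 6 (no LLM): render the video, then publish it.
    video = render_video(script)
    return post_video(video)
```

Each Claude request sees only what its step needs: the script step, for example, receives the research notes rather than the full list of topics.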

Chaining diagram in which "Input" flows through "Processing Task 1", "Processing Task 2" and "Processing Task 3" to "Output".

This approach lets you:

  • Split a large task into smaller subtasks that can't run in parallel because each depends on the previous result
  • Optionally run non-LLM processing between tasks
  • Keep Claude focused on one aspect of the overall task at a time
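
One way to picture the general pattern is a list of text-to-text functions applied in order, where some steps call Claude and others are ordinary code. The sketch below assumes an `ask` function that sends one prompt to Claude and returns the reply; `run_chain`, `llm_step`, and `collapse_whitespace` are hypothetical names chosen for illustration.

```python
from typing import Callable, Iterable

# A step takes the previous output and returns the next input.
Step = Callable[[str], str]


def run_chain(text: str, steps: Iterable[Step]) -> str:
    """Hypothetical runner: pass the text through each step in order."""
    for step in steps:
        text = step(text)
    return text


def llm_step(ask: Callable[[str], str], instruction: str) -> Step:
    """Hypothetical helper: wrap one focused instruction as a chain step.

    Assumption: `ask` sends a single prompt to Claude and returns the reply text.
    """
    return lambda text: ask(f"{instruction}\n\n{text}")


def collapse_whitespace(text: str) -> str:
    """Example non-LLM step: replace runs of whitespace with single spaces."""
    return " ".join(text.split())
```

A chain might then read `run_chain(article, [llm_step(ask, "Summarize this article."), collapse_whitespace, llm_step(ask, "Write a headline for this summary.")])`. Because every step has the same shape, you can add or remove non-LLM processing without touching the prompts.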

The Real-World Problem Chaining Solves

Chaining really pays off when Claude violates constraints in a complex prompt.

Picture this scenario: you're using Claude to write technical articles. You start with a simple prompt, but the output isn't quite right. Claude might mention it's an AI, use too many emojis, or write in a cringey tone. So you add constraints to your prompt.

User message to Claude: write an article on a programming technique, plus DO NOT constraints such as no condescending tone.

Over time, your prompt grows into a long list of "DO NOT" instructions. But no matter how many constraints you add, Claude sometimes still violates them by using emojis, mentioning it's an AI, or keeping that unprofessional tone.

User message passed from the server to Claude: write an article on a programming technique, then seven "DO NOT" constraints.

The Chaining Solution

Instead of piling more constraints onto one massive prompt, use a two-step chain:

  1. First request: Send your original prompt with all constraints, accepting that the article you get back may break some of them
  2. Second request: Send that article back to Claude with specific, focused instructions for revising it

Server sends a long prompt, Claude replies violating many constraints, then the server sends the revise prompt shown below.

Your follow-up prompt might look like:

Revise the article provided below. Follow these steps to rewrite the article:

  1. Identify any location where the text identifies the author as an AI and remove them
  2. Find and remove all emojis
  3. Locate any cringey writing and replace it with text that would be written by a technical writer

This approach works because each request gives Claude one job: the first is to write the article, and the second is to fix a short list of specific problems in text that already exists. Even if the initial response doesn't satisfy all your requirements, the follow-up prompt gives Claude a clear, focused task for improving it.
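
A minimal sketch of the two-step chain might look like the following. It assumes `client` is an Anthropic Python SDK client (such as `anthropic.Anthropic()`) and that you supply the model ID yourself; the helper names `ask` and `write_article`, the `<article>` tags, and the `max_tokens` value are illustrative choices.

```python
REVISE_PROMPT = """Revise the article provided below. Follow these steps to rewrite the article:
1. Identify any location where the text identifies the author as an AI and remove them
2. Find and remove all emojis
3. Locate any cringey writing and replace it with text that would be written by a technical writer"""


def ask(client, model: str, prompt: str) -> str:
    """Hypothetical helper: send one user message and return the reply text."""
    # Assumption: `client` is an Anthropic Python SDK client.
    response = client.messages.create(
        model=model,
        max_tokens=4096,  # assumption: large enough for one article
        messages=[{"role": "user", "content": prompt}],
    )
    # Keep only the text blocks from the response content.
    return "".join(block.text for block in response.content if block.type == "text")


def write_article(client, model: str, original_prompt: str) -> str:
    """Hypothetical helper: draft with the full prompt, then revise the draft."""
    # First request: the original prompt with all of its constraints.
    draft = ask(client, model, original_prompt)

    # Second request: the revision steps plus the draft.
    # The <article> tags are an illustrative way to separate draft from instructions.
    return ask(client, model, f"{REVISE_PROMPT}\n\n<article>\n{draft}\n</article>")
```

In this sketch the second request starts a fresh conversation, so Claude sees only the revision steps and the draft rather than the long list of "DO NOT" instructions.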

When to Use Chaining

Chaining workflows are particularly useful when:

  • You have a complex task with many constraints
  • Claude isn't consistently following all your requirements
  • You want to process or validate outputs between steps
  • You want each request to focus on one aspect of a larger task
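
Validating output between steps can be as simple as a few checks in ordinary code that decide whether a revision request is needed at all. The sketch below is one possible approach, assuming an `ask` function that sends one prompt to Claude and returns the reply; the function names, the two patterns, and the round limit are hypothetical, and both patterns are approximations that will miss some cases.

```python
import re
from typing import Callable, List, Tuple

# Assumption: these ranges cover many common emojis, but not all of them.
EMOJI = re.compile("[\U0001F300-\U0001FAFF\u2600-\u27BF]")
# Assumption: only a few common ways an author might identify as an AI.
AI_MENTION = re.compile(r"\bas an AI\b|\bI(?:'m| am) an AI\b", re.IGNORECASE)


def find_violations(text: str) -> List[str]:
    """Hypothetical non-LLM check: return one fix instruction per problem found."""
    problems = []
    if AI_MENTION.search(text):
        problems.append("Remove any text that identifies the author as an AI")
    if EMOJI.search(text):
        problems.append("Find and remove all emojis")
    return problems


def revise_until_clean(
    ask: Callable[[str], str],  # assumption: one prompt in, Claude's reply out
    draft: str,
    max_rounds: int = 2,        # assumption: cap on revision requests
) -> Tuple[str, List[str]]:
    """Request revisions only for detected problems; return the text and any left."""
    for _ in range(max_rounds):
        problems = find_violations(draft)
        if not problems:
            break  # nothing detected, so skip the extra request
        steps = "\n".join(f"{i}. {p}" for i, p in enumerate(problems, start=1))
        draft = ask(f"Revise the article below. Follow these steps:\n{steps}\n\n{draft}")
    return draft, find_violations(draft)
```

Checks like these suit mechanical constraints such as emojis. Subjective ones, such as a cringey tone, are hard to detect with a pattern and are better left to a revision prompt.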

Chaining takes extra requests and a little extra code, but it often produces more reliable results than cramming everything into a single, complex prompt. It's a pattern you'll reach for regularly as you build more sophisticated Claude-powered applications.