When Claude answers questions based on documents you provide, users might assume it's just pulling information from its training data, even when the answer comes from a specific source. The citations feature lets you show users exactly where Claude found its information, building trust and transparency into your AI applications.
Why Citations Matter
Without citations, Claude's responses appear to come from memory. Users have no way to verify the information or to tell that it's based on the documents you provided. Citations solve this by linking the claims in a response to the exact source passages that support them.
Enabling Citations
To enable citations, add the title and citations fields to the document content block in your message:
{
    "type": "document",
    "source": {
        "type": "base64",
        "media_type": "application/pdf",
        "data": file_bytes,  # the PDF as a base64-encoded string, not raw bytes
    },
    "title": "earth.pdf",  # name shown in citations
    "citations": {"enabled": True},  # turn on source tracking for this document
}
The title field gives your document a name that appears in citations. Setting enabled to True in the citations field tells Claude to track where it finds information.
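To see where the document block fits in a full request, here is a minimal sketch that encodes a PDF and sends it alongside a question. It assumes client is an Anthropic Python SDK client (anything exposing messages.create) and that you pass in your own model name. The helper names pdf_document and ask_with_citations and the max_tokens value are illustrative, not part of the SDK.

```python
import base64
from typing import Any, Dict, List


def pdf_document(pdf_bytes: bytes, title: str) -> Dict[str, Any]:
    """Hypothetical helper: wrap raw PDF bytes in a citation-enabled document block."""
    return {
        "type": "document",
        "source": {
            "type": "base64",
            "media_type": "application/pdf",
            # Encode the raw bytes, then decode to str so the block is JSON-serializable
            "data": base64.standard_b64encode(pdf_bytes).decode("utf-8"),
        },
        "title": title,
        "citations": {"enabled": True},
    }


def ask_with_citations(
    client: Any, model: str, documents: List[Dict[str, Any]], question: str
) -> Any:
    """Hypothetical helper: send document blocks and a question in one user turn."""
    # Documents go first, followed by the question as a text block
    content = documents + [{"type": "text", "text": question}]
    return client.messages.create(
        model=model,      # assumption: the caller supplies a valid model name
        max_tokens=1024,  # assumption: arbitrary limit chosen for illustration
        messages=[{"role": "user", "content": content}],
    )
```

Building every block through one helper keeps the citations setting consistent when a request contains several documents.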
Citation Structure
When citations are enabled, Claude's response becomes more structured. Instead of a single piece of text, you get a list of text blocks, and any block that makes a sourced claim carries its own list of citations.
Each citation into a PDF contains:
- cited_text - The exact text Claude is referencing from your document
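- document_index - Which document the text came from, counted from 0 in the order you provided them
- document_title - The title you assigned to the document
- start_page_number - The page where the cited text begins, counted from 1
- end_page_number - Where the cited range ends (exclusive, so one past the last cited page)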
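These fields can be read by walking the response's text blocks. The sketch below assumes the content has been converted to plain dicts shaped like the JSON response and that end_page_number is exclusive. The function names and the sample content are made up for illustration.

```python
from typing import Any, Dict, List


def page_label(citation: Dict[str, Any]) -> str:
    """Hypothetical helper: format the cited page range for display."""
    start = citation["start_page_number"]
    last = citation["end_page_number"] - 1  # assumption: the end page is exclusive
    return f"p. {start}" if last <= start else f"pp. {start}-{last}"


def list_sources(content: List[Dict[str, Any]]) -> List[str]:
    """Hypothetical helper: return one readable line per citation."""
    sources = []
    for block in content:
        if block.get("type") != "text":
            continue
        # Uncited blocks may omit "citations" or set it to None
        for citation in block.get("citations") or []:
            title = citation["document_title"]
            quote = citation["cited_text"]
            sources.append(f'{title}, {page_label(citation)}: "{quote}"')
    return sources


# Made-up sample content, not real API output
sample_content = [
    {"type": "text", "text": "According to the document, "},
    {
        "type": "text",
        "text": "Earth orbits the Sun.",
        "citations": [
            {
                "type": "page_location",
                "cited_text": "Earth orbits the Sun.",
                "document_index": 0,
                "document_title": "earth.pdf",
                "start_page_number": 1,
                "end_page_number": 2,
            }
        ],
    },
]

print(list_sources(sample_content))
# ['earth.pdf, p. 1: "Earth orbits the Sun."']
```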
Building Citation Interfaces
Citations are most useful when your interface displays them. For example, you can add numbered references to the response text that link to the details of each citation.
When users hover over or click citation numbers, they see exactly which document and pages Claude referenced. This transparency helps users verify information and builds confidence in Claude's responses.
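One possible way to build such an interface is to render each citation as a numbered superscript link, with a hover tooltip and a matching footnote. This sketch assumes dict-shaped response content with PDF citations; the render_with_footnotes name, the cite-N anchor IDs, and the HTML layout are all illustrative choices.

```python
from html import escape
from typing import Any, Dict, List, Tuple


def render_with_footnotes(content: List[Dict[str, Any]]) -> str:
    """Hypothetical helper: turn cited text blocks into HTML with numbered references."""
    numbers: Dict[Tuple[int, int, str], int] = {}  # source passage -> reference number
    body: List[str] = []
    notes: List[str] = []

    for block in content:
        if block.get("type") != "text":
            continue
        body.append(escape(block["text"]))

        for citation in block.get("citations") or []:
            page = citation["start_page_number"]
            title = escape(citation.get("document_title") or "Untitled")
            quote = escape(citation["cited_text"])  # also escapes quotes for the attribute
            key = (citation["document_index"], page, citation["cited_text"])

            # Reuse the number when the same passage is cited more than once
            if key not in numbers:
                numbers[key] = len(numbers) + 1
                notes.append(
                    f'<li id="cite-{numbers[key]}">{title}, page {page}: {quote}</li>'
                )

            n = numbers[key]
            # The title attribute gives a hover tooltip; the href jumps to the footnote
            body.append(
                f'<sup><a href="#cite-{n}" title="{title}, page {page}">[{n}]</a></sup>'
            )

    return f"<p>{''.join(body)}</p><ol>{''.join(notes)}</ol>"
```

Escaping matters here because both the response text and the cited passages are untrusted input as far as your page is concerned.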
Citations with Plain Text
Citations aren't limited to PDFs. You can also use them with plain text documents:
{
    "type": "document",
    "source": {
        "type": "text",
        "media_type": "text/plain",
        "data": article_text,  # the document as a plain string, no encoding needed
    },
    "title": "earth article",  # name shown in citations
    "citations": {"enabled": True},
}
With plain text, you get CitationCharLocation objects instead of page locations. These provide start and end character positions within the text, so you can highlight the exact sentences or paragraphs Claude referenced.
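As a rough illustration, those character positions can be used to slice the original text and mark the cited spans. The sketch assumes dict-shaped citations with a type of char_location, a 0-based start_char_index, and an exclusive end_char_index, all pointing at the same document. The highlight name, the [[ ]] markers, and the sample text are made up.

```python
from typing import Any, Dict, List


def highlight(source_text: str, citations: List[Dict[str, Any]]) -> str:
    """Hypothetical helper: wrap each cited span of source_text in [[ ]] markers."""
    # Assumption: indices are 0-based with an exclusive end, like Python slices
    spans = sorted(
        (c["start_char_index"], c["end_char_index"])
        for c in citations
        if c["type"] == "char_location"
    )

    parts: List[str] = []
    cursor = 0  # first character not yet copied to the output
    for start, end in spans:
        start = max(start, cursor)  # clip spans that overlap an earlier one
        if start >= end:
            continue
        parts.append(source_text[cursor:start])
        parts.append("[[" + source_text[start:end] + "]]")
        cursor = end
    parts.append(source_text[cursor:])
    return "".join(parts)


# Made-up sample document and citation, not real API output
article_text = "Earth orbits the Sun. It has one natural satellite."
sample = [{"type": "char_location", "start_char_index": 22, "end_char_index": 51}]

print(highlight(article_text, sample))
# Earth orbits the Sun. [[It has one natural satellite.]]
```

The indices only line up if you slice the exact string you sent, so avoid trimming or reformatting the text between the request and the highlighting step.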
When to Use Citations
Citations are most valuable when:
- Users need to verify that information is accurate
- You're working with sensitive or high-stakes documents
- Your application depends on transparent sourcing to earn users' trust
- Users might want to read the original source material
By implementing citations, you transform Claude from a "black box" that gives answers into a transparent system that shows its work, making your AI applications more trustworthy and verifiable.