When evaluating AI models that generate code, it isn't enough to check whether the response makes sense. You also need to verify that the generated code has valid syntax and follows the requested format. This is where code-based grading comes in.

How Code Grading Works

The evaluation checks each AI-generated response against three criteria, split between a code grader and a model grader:

  • Format - The response should return only the requested code type (Python, JSON, or Regex) without explanations
  • Valid Syntax - The generated code should actually parse correctly as the intended language
  • Task Following - The response should directly address what was asked and be accurate

The code grader handles the first two criteria, while the model grader evaluates task following. Together, they tell you both whether the output is well-formed and whether it solves the task.

Syntax Validation Functions

To check whether generated code has valid syntax, you can create three helper functions that attempt to parse the output. One parses it as JSON, one parses it into a Python abstract syntax tree, and one compiles it as a regex:

python
import ast
import json
import re

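def validate_json(text):
    """Return 10 if text parses as JSON, otherwise 0."""
    try:
        json.loads(text.strip())
        return 10
    except json.JSONDecodeError:
        return 0

def validate_python(text):
    """Return 10 if text parses as Python source, otherwise 0."""
    try:
        # ast.parse checks syntax only; it never executes the code
        ast.parse(text.strip())
        return 10
    except SyntaxError:
        return 0

def validate_regex(text):
    """Return 10 if text compiles as a regular expression, otherwise 0."""
    try:
        re.compile(text.strip())
        return 10
    except re.error:
        return 0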

Each function tries to parse the text in its respective format. If parsing succeeds, the function returns a perfect score of 10. If the parser raises an error, the syntax is invalid and the function returns 0.
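
To see how this scoring behaves, here is a minimal sketch that runs the same three parsers on a few made-up outputs. The score_parse helper and the sample strings are hypothetical and exist only for illustration.

```python
import ast
import json
import re


def score_parse(parser, error_type, text):
    """Hypothetical helper: 10 if the parser accepts the text, otherwise 0."""
    try:
        parser(text.strip())
        return 10
    except error_type:
        return 0


# The sample outputs below are invented for illustration
scores = {
    "bare_json": score_parse(json.loads, json.JSONDecodeError, '{"ok": true}'),
    "json_with_preamble": score_parse(
        json.loads, json.JSONDecodeError, 'Here is the JSON: {"ok": true}'
    ),
    "broken_python": score_parse(ast.parse, SyntaxError, "def f(:\n    pass"),
    "unbalanced_regex": score_parse(re.compile, re.error, "([a-z]+"),
    "regex_with_preamble": score_parse(
        re.compile, re.error, "Here is the regex: ^[a-z]+$"
    ),
}

for name, score in scores.items():
    print(name, score)
# bare_json 10
# json_with_preamble 0
# broken_python 0
# unbalanced_regex 0
# regex_with_preamble 10
```

A preamble makes the JSON parser fail, so the syntax check also catches that format violation. The regex check is more lenient: ordinary prose often compiles as a valid pattern, so extra explanation can slip through with a full score.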

Dataset Format Requirements

For the code grader to know which validator to use, your test cases need to specify the expected output format:

json
{
    "task": "Create a Python function to validate an AWS IAM username",
    "format": "python"
}

To include this format field in every generated test case, add it to the example output in your dataset generation prompt.
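
As a rough sketch, the prompt might look like the one in this example, paired with a check that every generated case names a supported format. The prompt wording, DATASET_PROMPT, and load_dataset are assumptions for illustration, so adapt them to your own generation step.

```python
import json

VALID_FORMATS = {"python", "json", "regex"}

# Hypothetical prompt: the example output includes the "format" field
DATASET_PROMPT = """
Generate test cases for tasks that require Python, JSON, or a regex.

Example output:
[
    {"task": "Description of the task", "format": "python"}
]

* "format" must be one of: python, json, regex
"""


def load_dataset(raw_text):
    """Hypothetical helper: parse the dataset and reject unsupported formats."""
    cases = json.loads(raw_text)
    for index, case in enumerate(cases):
        if case.get("format") not in VALID_FORMATS:
            raise ValueError(f"Test case {index} has a missing or unknown format")
    return cases


# Stand-in for the text a model would return for DATASET_PROMPT
raw = '[{"task": "Match an AWS region name", "format": "regex"}]'
dataset = load_dataset(raw)
print(dataset[0]["format"])  # regex
```

Checking the field when you load the dataset surfaces a bad test case right away, rather than as a confusing score later in the evaluation.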

Improving Prompt Clarity

To get better results from your AI model, make your prompt instructions more specific about the expected output format:

* Respond only with Python, JSON, or a plain Regex
* Do not add any comments or commentary or explanation
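
One way to apply these instructions to every test case is to append them when you build the prompt. In this minimal sketch, the build_prompt name and the opening sentence of the prompt are assumptions.

```python
# Output rules appended to every task
FORMAT_RULES = (
    "* Respond only with Python, JSON, or a plain Regex\n"
    "* Do not add any comments or commentary or explanation"
)


def build_prompt(test_case):
    """Hypothetical helper: combine the task with the output rules."""
    return (
        "Please solve the following task:\n\n"  # assumed wording
        f"{test_case['task']}\n\n"
        f"{FORMAT_RULES}"
    )


test_case = {
    "task": "Create a Python function to validate an AWS IAM username",
    "format": "python",
}
prompt = build_prompt(test_case)
print(prompt)
```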

You can also pre-fill the assistant message with an opening code fence and stop at the closing fence, which encourages the model to return just the raw code:

python
add_assistant_message(messages, "```code")
output = chat(messages, stop_sequences=["```"])

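The pre-fill prompts Claude to continue from inside a code block, and the generic "code" label means you don't have to specify Python, JSON, or Regex upfront. The stop sequence ends generation when Claude closes the block, so no trailing explanation reaches the output.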
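
The mechanics can be sketched without calling the API. Here, fake_chat is a hypothetical stand-in that returns a canned continuation and cuts it at the stop sequence, and the bodies of the message helpers are assumptions about how you might define them.

```python
FENCE = "`" * 3  # three backticks


def add_user_message(messages, text):
    # Assumed helper definition
    messages.append({"role": "user", "content": text})


def add_assistant_message(messages, text):
    # Assumed helper definition
    messages.append({"role": "assistant", "content": text})


def fake_chat(messages, stop_sequences):
    """Hypothetical stand-in for a model call; it ignores messages."""
    # Canned text a model might write after the pre-filled opening fence
    text = '\n{"Effect": "Allow"}\n' + FENCE + "\n\nThis JSON allows the action."
    # Keep only what comes before the first stop sequence
    for stop in stop_sequences:
        text = text.split(stop, 1)[0]
    return text


messages = []
add_user_message(messages, "Write a JSON object with Effect set to Allow")
add_assistant_message(messages, FENCE + "code")
output = fake_chat(messages, stop_sequences=[FENCE])
print(repr(output))  # '\n{"Effect": "Allow"}\n'
```

The result still carries surrounding newlines, which the validators remove by calling strip() before parsing.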

Combining Scores

First, pick the validator that matches each test case:

python
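def grade_syntax(output, test_case):
    """Score the output with the validator for the test case's format."""
    if test_case["format"] == "json":
        return validate_json(output)
    if test_case["format"] == "python":
        return validate_python(output)
    # Any other format value falls through to the regex validator
    return validate_regex(output)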
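
Because any unrecognized format falls through to the regex check, a typo such as "pyhton" would be graded as a regex without warning. One possible alternative, sketched here with the hypothetical names PARSERS and grade_syntax_strict, swaps the if statements for a lookup table that fails loudly instead.

```python
import ast
import json
import re

# Hypothetical table: format -> (parser, error raised on invalid syntax)
PARSERS = {
    "json": (json.loads, json.JSONDecodeError),
    "python": (ast.parse, SyntaxError),
    "regex": (re.compile, re.error),
}


def grade_syntax_strict(output, test_case):
    """Hypothetical variant that rejects unknown formats."""
    fmt = test_case["format"]
    if fmt not in PARSERS:
        raise ValueError(f"Unknown format: {fmt!r}")
    parser, error_type = PARSERS[fmt]
    try:
        parser(output.strip())
        return 10
    except error_type:
        return 0


print(grade_syntax_strict("x = 1", {"format": "python"}))  # 10
print(grade_syntax_strict("{bad json", {"format": "json"}))  # 0
```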

The final step is merging the model grader score with the code grader score. A simple approach is to average them inside run_test_case:

python
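# Task following, judged by the model grader
model_grade = grade_by_model(test_case, output)
model_score = model_grade["score"]
# Format and syntax, checked by the code grader
syntax_score = grade_syntax(output, test_case)

# Equal-weight average of the two scores
score = (model_score + syntax_score) / 2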

This gives equal weight to content quality and technical correctness. You can adjust the weights depending on which matters more for your use case.
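
A weighted version could look like this minimal sketch, assuming both scores share the same scale with a maximum of 10. The combine_scores function, its model_weight parameter, and the sample scores are hypothetical.

```python
def combine_scores(model_score, syntax_score, model_weight=0.5):
    """Hypothetical helper: weighted average of the two grader scores.

    Assumes both scores use the same scale. The syntax score receives
    whatever weight is not assigned to the model score.
    """
    if not 0 <= model_weight <= 1:
        raise ValueError("model_weight must be between 0 and 1")
    return model_weight * model_score + (1 - model_weight) * syntax_score


# Illustrative scores only
print(combine_scores(8, 10))  # 9.0, same as the plain average
print(combine_scores(8, 10, model_weight=0.75))  # 8.5, favors content quality
print(combine_scores(8, 0, model_weight=0.25))  # 2.0, penalizes invalid syntax
```

Lowering model_weight makes sense when the output feeds directly into another program, where invalid syntax makes even a thoughtful answer unusable.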

Testing Your Implementation

Once you've implemented code grading, run your evaluation to get a baseline score. The score itself isn't inherently good or bad; what matters is whether you can raise it by refining your prompts. This gives you a quantitative measure of prompt engineering progress instead of a subjective impression.
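
Comparing a revised prompt against the baseline might look like this sketch. The average_score helper and the result fields are hypothetical, and the scores are placeholder values rather than real evaluation results.

```python
from statistics import mean


def average_score(results):
    """Hypothetical helper: mean of the combined score across test cases."""
    return mean((r["model_score"] + r["syntax_score"]) / 2 for r in results)


# Placeholder values: one entry per test case, same dataset for both runs
baseline_run = [
    {"model_score": 8, "syntax_score": 10},
    {"model_score": 6, "syntax_score": 0},
    {"model_score": 8, "syntax_score": 10},
]
revised_run = [
    {"model_score": 8, "syntax_score": 10},
    {"model_score": 8, "syntax_score": 10},
    {"model_score": 8, "syntax_score": 10},
]

baseline = average_score(baseline_run)
revised = average_score(revised_run)
print(f"baseline={baseline:.2f} revised={revised:.2f} change={revised - baseline:+.2f}")
# baseline=7.00 revised=9.00 change=+2.00
```

Keep the dataset and graders fixed between runs so the comparison reflects the prompt change rather than a different test.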