Contextual retrieval improves the accuracy of a RAG pipeline by addressing a fundamental problem: when you split a document into chunks, each chunk loses its connection to the rest of the document.

The Problem with Standard Chunking

When you break a source document into chunks for your vector database, each chunk carries no record of where it came from or how it relates to the rest of the document. This can hurt retrieval accuracy: a chunk may answer a query yet lack the names or terms that would let the retriever match it.
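
Here's a minimal sketch of the problem, using simple word overlap as a stand-in for real retrieval scoring. The document text, the incident ID INC-0001, the query, and the `terms` helper are all invented for illustration.

```python
import re

# Hypothetical document, invented for this example
document = (
    "Cybersecurity Analysis\n\n"
    "The team traced INC-0001 to a misconfigured server.\n\n"
    "A patch was deployed two days later."
)
chunks = document.split("\n\n")  # Naive chunking: one chunk per paragraph


def terms(text):
    # Hypothetical helper: lowercase words, keeping hyphenated IDs intact
    return set(re.findall(r"[a-z0-9-]+", text.lower()))


query = terms("INC-0001 resolution date")

# Score each chunk by how many query terms it contains
scores = [len(query & terms(chunk)) for chunk in chunks]
print(scores)  # [0, 1, 0]
```

The last chunk holds the answer but scores zero, because the incident ID stayed behind in the previous chunk.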

[Figure: Text chunks, two citing incident INC-2023-Q4-011, and the source document feed a prompt asking Claude to situate the chunk.]

How Contextual Retrieval Works

Contextual retrieval adds a preprocessing step before inserting chunks into your retriever database. Here's the process:

  • Take each individual chunk and the original source document
  • Send both to Claude with a specific prompt asking it to add context
  • Claude generates a short snippet that "situates" the chunk within the larger document
  • Combine this context with the original chunk to create a "contextualized chunk"
  • Use the contextualized chunk in your vector and BM25 indexes
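
The steps above can be sketched as a single loop. This is a rough outline under two assumptions: `generate_context` is a hypothetical callable standing in for the request to Claude, and plain lists stand in for the vector and BM25 indexes.

```python
def index_with_context(chunks, source_text, generate_context, indexes):
    # Hypothetical pipeline: contextualize each chunk once, then index it everywhere
    for chunk in chunks:
        context = generate_context(chunk, source_text)  # Assumed stand-in for Claude
        contextualized_chunk = context + "\n" + chunk
        for index in indexes:
            index.append(contextualized_chunk)


def fake_context(chunk, source_text):
    # Placeholder for the model: reuses the document's first line as context
    return "From: " + source_text.splitlines()[0]


source_text = "Annual Report\nRevenue grew.\nCosts fell."  # Invented sample text
vector_index, bm25_index = [], []  # Lists standing in for real indexes

index_with_context(
    ["Revenue grew.", "Costs fell."],
    source_text,
    fake_context,
    [vector_index, bm25_index],
)
```

Generating the context once per chunk and reusing it keeps both indexes consistent and avoids a second API call.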

[Figure: Claude's context snippet plus an input chunk headed "Section 1: Software Engineering" merge into one contextualized chunk.]

For example, if you have a section about software engineering that mentions a 2023 incident, Claude might generate context like: "This section is from a larger report about a cross-discipline group. It includes mention of INC-2023-04-011, which is also mentioned in the Cybersecurity Analysis section."
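
To see why a snippet like this helps keyword search, here's a small sketch that counts matching query words with and without the added context. The chunk body, the query, and the `overlap` helper are assumptions, the snippet is paraphrased, and word overlap is a much cruder measure than BM25.

```python
import re


def overlap(query, text):
    # Hypothetical scorer: number of distinct query words found in the text
    query_words = set(re.findall(r"[a-z0-9-]+", query.lower()))
    text_words = set(re.findall(r"[a-z0-9-]+", text.lower()))
    return len(query_words & text_words)


# Invented chunk body and a paraphrased context snippet
chunk = "Section 1: Software Engineering\nThe team responded to the incident."
context = (
    "This section is from a larger report about a cross-discipline group. "
    "It mentions an incident also covered in the Cybersecurity Analysis section."
)

query = "cybersecurity analysis report"
raw_score = overlap(query, chunk)
contextual_score = overlap(query, context + "\n" + chunk)
print(raw_score, contextual_score)  # 0 3
```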

Handling Large Documents

A source document is sometimes too large to fit into Claude's context window. You can still use contextual retrieval by sending only part of the document as context.

[Figure: Nine chunks of a document, with only chunks 1 to 3, 7, and 8 given as context for the target, chunk 9.]

Instead of including the entire document, provide:

  • A few chunks from the start of the document (often containing summaries or abstracts)
  • Chunks immediately before the chunk you're contextualizing

This approach gives Claude enough information to understand the document's structure and the chunk's immediate surroundings while keeping the prompt within the context window.
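
One way to express this selection is sketched here, reproducing the nine-chunk case from the figure. The `select_context` function and its parameter names are hypothetical, and leaving the target chunk out of its own context is an assumed design choice.

```python
def select_context(chunks, i, num_start=3, num_prev=2):
    # Hypothetical helper: pick context chunks for the chunk at index i
    start = set(range(min(num_start, len(chunks))))  # Opening chunks
    previous = set(range(max(0, i - num_prev), i))  # Chunks right before i

    # The union drops overlaps; sorting restores document order
    indices = sorted((start | previous) - {i})
    return [chunks[j] for j in indices]


chunks = [f"chunk {n}" for n in range(1, 10)]
print(select_context(chunks, 8))
# ['chunk 1', 'chunk 2', 'chunk 3', 'chunk 7', 'chunk 8']
```

The context never exceeds `num_start + num_prev` chunks, no matter how long the document is.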

Implementation Example

Here's a basic function for adding context to chunks:

```python
# Assumes add_user_message, chat, and text_from_message are defined elsewhere
def add_context(text_chunk, source_text):
    prompt = f"""
Write a short and succinct snippet of text to situate this chunk within the
overall source document for the purposes of improving search retrieval of the chunk.

Here is the original source document:
<document>
{source_text}
</document>

Here is the chunk we want to situate within the whole document:
<chunk>
{text_chunk}
</chunk>

Answer only with the succinct context and nothing else.
"""

    # Ask Claude for the context snippet
    messages = []
    add_user_message(messages, prompt)
    result = chat(messages)

    # Prepend the snippet to the original chunk
    return text_from_message(result) + "\n" + text_chunk
```
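
The function relies on three helpers that aren't shown here. This is one possible version of them, assuming a client shaped like the one in the Anthropic Python SDK. The bodies are guesses rather than the course's own definitions, and `make_chat` and the `max_tokens` default are hypothetical additions.

```python
def add_user_message(messages, text):
    # Assumed behavior: append one user turn to the conversation
    messages.append({"role": "user", "content": text})


def make_chat(client, model, max_tokens=300):
    # Hypothetical factory: binds a client and model so callers only pass messages
    def chat(messages):
        return client.messages.create(
            model=model, max_tokens=max_tokens, messages=messages
        )

    return chat


def text_from_message(message):
    # Assumed behavior: join the text blocks of the response, skipping other types
    return "\n".join(
        block.text for block in message.content if block.type == "text"
    )
```

With the SDK installed, `chat = make_chat(anthropic.Anthropic(), model)` would provide the `chat` function, where `model` is the name of the Claude model you want to use.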

For large documents, pass a selection of opening and preceding chunks in place of the full source text:

python
# Add context to each chunk, then add to the retriever
num_start_chunks = 2
num_prev_chunks = 2

for i, chunk in enumerate(chunks):
    context_parts = []
    
    # Initial set of chunks from the start of the doc
    context_parts.extend(chunks[: min(num_start_chunks, len(chunks))])
    
    # Additional chunks ahead of the current chunk we're contextualizing
    start_idx = max(0, i - num_prev_chunks)
    context_parts.extend(chunks[start_idx:i])
    
    context = "\n".join(context_parts)
    
    contextualized_chunk = add_context(chunk, context)
    retriever.add_document({"content": contextualized_chunk})

When to Use Contextual Retrieval

This technique is most valuable when:

  • Your documents have complex internal relationships between sections
  • Chunks reference concepts defined elsewhere in the document
  • Understanding the document structure is important for accurate retrieval
  • You're working with technical documents, reports, or academic papers

Contextual retrieval adds processing time and cost, since each chunk requires an additional API call at indexing time. In exchange, it can significantly improve retrieval accuracy for complex documents whose chunks depend on one another for meaning.
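
For a rough sense of that cost, this sketch estimates total input tokens. It assumes equally sized chunks, one call per chunk, and no caching, and it ignores the prompt instructions and output tokens. The function and the sample numbers are hypothetical.

```python
def estimate_input_tokens(num_chunks, tokens_per_chunk, context_chunks=None):
    # Hypothetical estimate; None means the whole document is sent as context
    if context_chunks is None:
        context_chunks = num_chunks

    # Each call sends the context plus the chunk being situated
    tokens_per_call = (context_chunks + 1) * tokens_per_chunk
    return num_chunks * tokens_per_call


# Invented sizes: 100 chunks of 500 tokens each
full = estimate_input_tokens(100, 500)
reduced = estimate_input_tokens(100, 500, context_chunks=4)
print(full, reduced)  # 5050000 250000
```

Under these assumptions, sending the full document grows quadratically with the number of chunks, while a fixed context size grows linearly.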