Controlling model output

Lesson 8 · 7 min

Beyond crafting better prompts, there are two techniques for controlling Claude's output: prefilled assistant messages and stop sequences. The first controls how Claude's response begins, and the second controls where Claude stops generating text.

Prefilled Assistant Messages

Message prefilling lets you write the beginning of Claude's response, and Claude continues from that starting point. This technique is useful for steering Claude in a specific direction.

Diagram of the user message "Is tea or coffee better at breakfast?" sent to Claude, with the assistant reply shown as "???".

Here's how it works: instead of sending only a user message, you add an assistant message at the end of your message list. Claude treats this assistant message as a response it has already started, so it continues from where the text leaves off.

Diagram of Claude continuing the prefilled text with "it has higher caffeine content which helps with alertness in the morning".

For example, if you ask "Is tea or coffee better at breakfast?" without prefilling, Claude typically gives a balanced response mentioning both options. But if you add an assistant message saying "Coffee is better because", Claude will continue from there and build a case for coffee.

The key thing to understand is that Claude continues from exactly where your prefilled text ends. If you write "Coffee is better because", Claude won't repeat that text. It picks up right after "because" and completes the thought, so the response contains only the continuation.
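
Because the prefill isn't repeated, you usually need to join it back on before showing the answer to a user. Here is a minimal sketch with no API call: `full_response` is a hypothetical helper, and the continuation (including its leading space) is a hard-coded stand-in for what Claude might return.

```python
def full_response(prefill, continuation):
    """Hypothetical helper: rebuild the complete reply."""
    # Plain concatenation, since the continuation starts where the prefill ends
    return prefill + continuation


prefill = "Coffee is better because"
# Assumption: stand-in for Claude's output, including the leading space
continuation = " it has higher caffeine content which helps with alertness in the morning"

answer = full_response(prefill, continuation)
print(answer)
```

The helper adds no separator of its own, so it also works when a prefill ends in the middle of a word or on an opening bracket.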

Here's the code structure:

python
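# Assumes the add_user_message, add_assistant_message, and chat helpers are defined
messages = []
add_user_message(messages, "Is tea or coffee better at breakfast?")
# The final assistant message is the prefill that Claude continues from
add_assistant_message(messages, "Coffee is better because")
answer = chat(messages)  # Contains only the text after "because"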
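
If you don't have the two message helpers handy, they can be sketched as follows. The function bodies are an assumption: each one simply appends a dictionary with `role` and `content` keys, which is the message shape the Messages API accepts.

```python
def add_user_message(messages, text):
    # Assumed implementation: append a user turn
    messages.append({"role": "user", "content": text})


def add_assistant_message(messages, text):
    # Assumed implementation: append an assistant turn
    messages.append({"role": "assistant", "content": text})


messages = []
add_user_message(messages, "Is tea or coffee better at breakfast?")
add_assistant_message(messages, "Coffee is better because")

# The prefill is the last entry in the list
print(messages[-1])
# {'role': 'assistant', 'content': 'Coffee is better because'}
```

There is no special prefill parameter here: the assistant message acts as a prefill because it comes last.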

You can steer Claude in any direction using this technique:

  • Favor coffee: "Coffee is better because"
  • Favor tea: "Tea is better because"
  • Take a contrarian stance: "Neither is very good because"
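
To compare the three stances side by side, one option is to build a separate message list for each prefill. In this sketch, `build_messages` and the stance labels are hypothetical names, and no request is sent.

```python
QUESTION = "Is tea or coffee better at breakfast?"

# Hypothetical labels mapped to the three prefills
PREFILLS = {
    "coffee": "Coffee is better because",
    "tea": "Tea is better because",
    "contrarian": "Neither is very good because",
}


def build_messages(question, prefill):
    """Hypothetical helper: return a fresh conversation ending in a prefill."""
    return [
        {"role": "user", "content": question},
        {"role": "assistant", "content": prefill},
    ]


conversations = {
    stance: build_messages(QUESTION, prefill)
    for stance, prefill in PREFILLS.items()
}

# Each list could now be passed to chat() on its own
for stance, conversation in conversations.items():
    print(stance, "->", conversation[-1]["content"])
```

Using a fresh list per stance keeps one prefill from leaking into the next request.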

Stop Sequences

Stop sequences force Claude to end its response as soon as it generates a specific string of characters. They are useful for controlling where a response ends and, as a result, how long it is.

Diagram of the user message "Count from 1 to 10" sent to Claude with stop sequences set to "5", and the reply "1, 2, 3, 4,".

The concept is straightforward: you provide a list of strings, and when Claude generates any of them, it immediately stops and returns the text generated up to that point. The matched string itself is left out of the returned text.
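
You can get a feel for this behavior with a local simulation. The `apply_stop_sequences` function is hypothetical and walks a fixed string one character at a time as a simplification; the real check happens on the API side while Claude generates tokens.

```python
def apply_stop_sequences(text, stop_sequences):
    """Hypothetical simulation: cut text at the first completed stop sequence."""
    for end in range(1, len(text) + 1):
        generated = text[:end]  # Text "generated" so far
        for stop in stop_sequences:
            if generated.endswith(stop):
                # Drop the stop sequence itself from the result
                return generated[: end - len(stop)]
    return text  # No stop sequence appeared


counting = "1, 2, 3, 4, 5, 6, 7, 8, 9, 10"
result = apply_stop_sequences(counting, ["7", "3"])
print(repr(result))  # '1, 2, '
```

Here "3" ends the output even though "7" comes first in the list, because "3" appears earlier in the text.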

To use stop sequences, let your chat function take a list of them:

python
def chat(messages, system=None, temperature=1.0, stop_sequences=[]):
    params = {
        "model": model,
        "max_tokens": 1000,
        "messages": messages,
        "temperature": temperature
    }
    if system:
        params["system"] = system
    if stop_sequences:
        params["stop_sequences"] = stop_sequences

    message = client.messages.create(**params)
    return message.content[0].text
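
Since `chat` returns only the text, it doesn't tell you whether a stop sequence actually fired. The API's message object carries `stop_reason` and `stop_sequence` fields for that. A minimal sketch, where `describe_stop` is a hypothetical helper and a `SimpleNamespace` stands in for a real response:

```python
from types import SimpleNamespace


def describe_stop(message):
    """Hypothetical helper: explain why generation ended."""
    if message.stop_reason == "stop_sequence":
        # stop_sequence holds the string that was matched
        return f"stopped at {message.stop_sequence!r}"
    if message.stop_reason == "max_tokens":
        return "cut off by max_tokens"
    return f"ended with {message.stop_reason}"


# Assumption: stand-in for the object returned by client.messages.create()
message = SimpleNamespace(stop_reason="stop_sequence", stop_sequence="5")
print(describe_stop(message))  # stopped at '5'
```

This check helps when you pass several stop sequences and need to know which one ended the response.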

For example, ask Claude to "Count from 1 to 10" with a stop sequence of "5":

python
messages = []  # Start fresh so earlier messages don't carry over
add_user_message(messages, "Count from 1 to 10")
answer = chat(messages, stop_sequences=["5"])

This returns "1, 2, 3, 4, ". Generation stops at the "5", which is not included in the output.

You can be more precise with your stop sequences. To avoid the trailing comma and space, use stop_sequences=[", 5"] instead. The separator is now part of the stop sequence, so you get a cleaner result: "1, 2, 3, 4".
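
The difference between the two stop sequences is easy to check on plain strings. In this sketch, `truncate_at` is a hypothetical stand-in for the API's cutoff, and both number formats are assumed examples of how Claude might write the list.

```python
def truncate_at(text, stop):
    """Hypothetical stand-in: keep everything before the first match."""
    return text.split(stop, 1)[0]


# Assumption: two ways Claude might format the count
commas = ", ".join(str(n) for n in range(1, 11))
lines = "\n".join(str(n) for n in range(1, 11))

print(repr(truncate_at(commas, "5")))    # '1, 2, 3, 4, '
print(repr(truncate_at(commas, ", 5")))  # '1, 2, 3, 4'

# ", 5" never appears in the one-number-per-line format, so nothing is cut
print(truncate_at(lines, ", 5") == lines)  # True
```

The more specific sequence gives cleaner output, but it only fires if Claude uses that exact formatting.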

Stop sequences are particularly useful for:

  • Limiting list lengths
  • Stopping at specific markers or delimiters
  • Creating consistent output formats
  • Preventing overly long responses
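
Stopping at a delimiter pairs naturally with prefilling: prefill an opening marker and stop on the closing one. A minimal sketch, assuming a made-up `<items>` marker and a hypothetical `fake_chat` function that returns canned text instead of calling the API:

```python
def fake_chat(messages, stop_sequences=None):
    """Hypothetical stand-in for chat(); ignores messages and uses canned text."""
    text = "\ntea\ncoffee\njuice\n</items>\nLet me know if you want more!"
    for stop in stop_sequences or []:
        text = text.split(stop, 1)[0]  # Keep only what precedes the stop string
    return text


messages = [
    {"role": "user", "content": "List three breakfast drinks, one per line."},
    # The prefill opens the marker (an assumed format), skipping any preamble
    {"role": "assistant", "content": "<items>"},
]

# The stop sequence drops the closing marker and any commentary after it
raw = fake_chat(messages, stop_sequences=["</items>"])
items = raw.strip().splitlines()
print(items)  # ['tea', 'coffee', 'juice']
```

With both ends fixed, the returned text should be just the content between the markers, which makes it simpler to parse.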

Both techniques give you fine-grained control over Claude's output, helping you get more predictable and targeted responses in your applications.