Prompts in MCP servers let you define pre-built, high-quality instructions that clients can use instead of writing their own prompts from scratch. Think of them as carefully crafted templates that tend to give better results than what users would write on their own.

Why Use Prompts?

Let's say you want Claude to reformat a document into Markdown. A user could just type "convert report.pdf to markdown" and get decent results. But they'd probably get much better output from a thoroughly tested prompt that you designed specifically for document formatting.

The key insight is that prompts don't unlock anything users couldn't do themselves. They package the prompt engineering and testing that the MCP server authors have already done, so users don't have to repeat it.

How Prompts Work

A prompt defines a set of user and assistant messages that clients can use directly. When a client requests a prompt by name and supplies its arguments, your server fills in those arguments and returns a list of messages that the client can pass on to Claude.
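
To make that exchange concrete, here is a minimal sketch using plain dictionaries. The request and reply follow the shape of the protocol's prompts/get method, but the reply text is made up for illustration, and to_claude_messages is a hypothetical helper that assumes text-only content.

```python
import json

# What the client asks for: a prompt name plus its arguments.
request = {
    "jsonrpc": "2.0",
    "id": 1,
    "method": "prompts/get",
    "params": {"name": "format", "arguments": {"doc_id": "report.pdf"}},
}

# An illustrative reply; the message text is a placeholder.
response = {
    "jsonrpc": "2.0",
    "id": 1,
    "result": {
        "messages": [
            {
                "role": "user",
                "content": {"type": "text", "text": "Reformat report.pdf as Markdown."},
            }
        ]
    },
}


def to_claude_messages(result: dict) -> list[dict]:
    """Hypothetical helper: flatten text messages into role/content pairs."""
    return [
        {"role": message["role"], "content": message["content"]["text"]}
        for message in result["messages"]
        # Assumption: non-text content (images, resources) is skipped.
        if message["content"]["type"] == "text"
    ]


messages = to_claude_messages(response["result"])
print(json.dumps(messages))
# [{"role": "user", "content": "Reformat report.pdf as Markdown."}]
```

In practice an MCP client library handles the JSON-RPC envelope for you, so your own code is usually limited to the small conversion step.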

On the server, a prompt is a decorated function. The basic structure looks like this:

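python
from mcp.server.fastmcp import FastMCP
from mcp.server.fastmcp.prompts import base
from pydantic import Field

mcp = FastMCP("documents")  # The server name is a placeholder


@mcp.prompt(
    name="format",
    description="Rewrites the contents of a document in Markdown format",
)
def format_document(
    doc_id: str = Field(description="Id of the document to format"),
) -> list[base.Message]:
    # Return a list of messages (this text is a placeholder)
    return [base.UserMessage(f"Reformat document {doc_id} as Markdown.")]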
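
It can help to picture what a decorator like this has to do: record the prompt's name, description, and arguments so clients can discover it, then call the function when the prompt is requested. The toy registry below is a simplified sketch of that idea, not FastMCP's actual code. The names prompt, PROMPTS, list_prompts, and get_prompt are hypothetical, and it uses plain dictionaries in place of Field and base.Message.

```python
import inspect

# Hypothetical registry: prompt name -> function and metadata.
PROMPTS: dict[str, dict] = {}


def prompt(name: str, description: str):
    """Toy stand-in for a prompt decorator; it only records metadata."""

    def register(fn):
        # Assumption: a parameter without a default value is required.
        arguments = [
            {"name": p.name, "required": p.default is inspect.Parameter.empty}
            for p in inspect.signature(fn).parameters.values()
        ]
        PROMPTS[name] = {"fn": fn, "description": description, "arguments": arguments}
        return fn

    return register


@prompt(name="format", description="Rewrites the contents of a document in Markdown format")
def format_document(doc_id: str) -> list[dict]:
    # Placeholder prompt text.
    return [{"role": "user", "content": f"Reformat document {doc_id} as Markdown."}]


def list_prompts() -> list[dict]:
    """Return what a client needs in order to display the available prompts."""
    return [
        {"name": name, "description": entry["description"], "arguments": entry["arguments"]}
        for name, entry in PROMPTS.items()
    ]


def get_prompt(name: str, arguments: dict) -> list[dict]:
    """Look up the prompt and call it with the client's arguments."""
    return PROMPTS[name]["fn"](**arguments)


print(list_prompts())
print(get_prompt("format", {"doc_id": "report.pdf"}))
```

The name and description are what clients see when they list prompts, so they are worth writing as carefully as the prompt text itself.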

Building a Format Command

Here's a practical example. We'll create a format command that lets users type /format doc_id to reformat any document into markdown syntax.
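
The slash syntax is handled by the client, which has to turn the typed line into a prompt name and arguments. One possible way to do that is sketched below. The function parse_command and the PROMPT_ARGS table are hypothetical, and the sketch assumes arguments are typed in the order the prompt declares them.

```python
import shlex

# Hypothetical table; a real client could build it from the server's prompt list.
PROMPT_ARGS = {"format": ["doc_id"]}


def parse_command(line: str) -> dict:
    """Turn '/format report.pdf' into a prompt name and an argument mapping."""
    if not line.startswith("/"):
        raise ValueError("commands must start with '/'")

    # shlex keeps quoted ids that contain spaces together.
    parts = shlex.split(line[1:])
    if not parts or parts[0] not in PROMPT_ARGS:
        raise ValueError(f"unknown command: {line}")

    name, values = parts[0], parts[1:]
    expected = PROMPT_ARGS[name]
    if len(values) != len(expected):
        raise ValueError(f"/{name} expects: {' '.join(expected)}")

    # Assumption: values are positional and match the declared argument order.
    return {"name": name, "arguments": dict(zip(expected, values))}


print(parse_command("/format report.pdf"))
# {'name': 'format', 'arguments': {'doc_id': 'report.pdf'}}
```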

The prompt implementation includes detailed instructions for Claude:

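python
from mcp.server.fastmcp import FastMCP
from mcp.server.fastmcp.prompts import base
from pydantic import Field

mcp = FastMCP("documents")  # The server name is a placeholder


# The decorator registers the function; without it, clients can't see the prompt
@mcp.prompt(
    name="format",
    description="Rewrites the contents of a document in Markdown format",
)
def format_document(
    doc_id: str = Field(description="Id of the document to format"),
) -> list[base.Message]:
    # The f-string interpolates doc_id into the instructions
    prompt = f"""
Your goal is to reformat a document to be written with markdown syntax.

The id of the document you need to reformat is:

{doc_id}

Add in headers, bullet points, tables, etc. as necessary. Feel free to add in structure.
Use the 'edit_document' tool to edit the document. After the document has been reformatted...
"""

    return [base.UserMessage(prompt)]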

Testing Your Prompts

You can test prompts using the MCP Inspector. Navigate to the Prompts tab, select your prompt, and provide any required parameters.

The Inspector shows you exactly which messages will be sent to Claude, including how your parameters are interpolated into the prompt text.
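
The same interpolation check can also be automated. A minimal sketch, assuming you move the prompt text into a plain function (build_format_prompt is a hypothetical name, and the text is abbreviated from the example) so it can be checked without starting a server:

```python
def build_format_prompt(doc_id: str) -> str:
    """Hypothetical helper that returns only the prompt text (abbreviated)."""
    return (
        "Your goal is to reformat a document to be written with markdown syntax.\n\n"
        f"The id of the document you need to reformat is:\n\n{doc_id}\n\n"
        "Use the 'edit_document' tool to edit the document."
    )


def check_format_prompt(doc_id: str) -> None:
    """Raise AssertionError if the rendered prompt is missing something."""
    text = build_format_prompt(doc_id)
    # The argument should appear on a line of its own.
    assert doc_id in text.splitlines()
    # A literal placeholder would suggest a forgotten f-string prefix.
    assert "{doc_id}" not in text
    # The prompt should still name the tool Claude is expected to call.
    assert "edit_document" in text


check_format_prompt("report.pdf")
print("ok")
```

Checks like these catch templating mistakes only. Judging the quality of Claude's output still means running the prompt on real documents.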

Key Benefits

  • Quality control - You can test and refine prompts before users see them
  • Consistency - Every user sends the same tested instructions, so results vary less
  • Specialization - Prompts can be tailored to your server's specific domain
  • Reusability - Multiple clients can use the same well-crafted prompts

Implementation Details

Don't forget to import the base module for message types, along with Field for describing parameters:

python
from mcp.server.fastmcp import FastMCP
from mcp.server.fastmcp.prompts import base
from pydantic import Field

Prompts should be high-quality, well-tested, and relevant to your MCP server's overall purpose. In our document management example, a formatting prompt is a natural fit because the server specializes in document operations.