Defining tools with MCP

Lesson 52 · 10 min

Building an MCP server is much simpler with the official Python SDK. Instead of writing complex JSON schemas by hand, you define tools as decorated Python functions and let the SDK generate the schemas for you.

Figure: Our MCP server's read and update tools connected to four files: document.pdf, spreadsheet.xlsx, report.txt and spec.md.

In this example, we're creating a document management server with two core tools: one to read documents and another to update them. All documents exist in memory as a simple dictionary where keys are document IDs and values are the content.
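
The tools in this lesson look documents up in a dictionary named docs. Here is a minimal sketch of what it might look like, assuming the four file names above serve as document IDs. The contents are made-up placeholder text.

```python
# In-memory document store: document ID -> text content.
# Assumption: file names are used as IDs; the values are placeholder text.
docs: dict[str, str] = {
    "document.pdf": "Placeholder text for the PDF.",
    "spreadsheet.xlsx": "Placeholder text for the spreadsheet.",
    "report.txt": "Placeholder text for the report.",
    "spec.md": "Placeholder text for the spec.",
}
```

Nothing here touches the disk, so any edits are lost when the server process exits.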

Setting Up the MCP Server

The project uses version 1 of the MCP Python SDK, and its setup installs that version for you. If you set up your own project, install "mcp[cli]<2". Version 2 renamed FastMCP to MCPServer, so the FastMCP import used in this lesson fails on version 2.
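
If you aren't sure which version your environment has, a quick check can save some debugging before you try importing FastMCP. This is a minimal sketch using only the standard library; is_supported is a hypothetical helper, not part of the SDK.

```python
from importlib.metadata import PackageNotFoundError, version


def is_supported(version_string: str) -> bool:
    """Hypothetical helper: True when the major version is below 2."""
    major = int(version_string.split(".")[0])
    return major < 2


try:
    installed = version("mcp")  # Version string of the installed "mcp" distribution
except PackageNotFoundError:
    print('mcp is not installed; install "mcp[cli]<2"')
else:
    status = "OK" if is_supported(installed) else 'too new; install "mcp[cli]<2"'
    print(f"mcp {installed}: {status}")
```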

The MCP Python SDK makes server creation straightforward. After the imports, initializing a server takes just one line:

python
from mcp.server.fastmcp import FastMCP
from pydantic import Field

mcp = FastMCP("DocumentMCP", log_level="ERROR")

This creates an MCP server object that handles tool definitions, client connections, and message routing. It starts serving requests once you call mcp.run().

Tool Definition with Decorators

The SDK's decorator approach eliminates the need for manual JSON schema writing. Here's how you define a simple tool:

python
@mcp.tool(
    name="add_ints",
    description="Add two integers together",
)
def tool_fn(
    a=Field(description="First number to add"),
    b=Field(description="Second number to add"),
) -> int:
    return a + b

Behind the scenes, the SDK combines the tool's name and description with each parameter's type hint and Field description to generate the tool schema Claude needs to understand when and how to use your tool.
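
To make that step less magical, here is a simplified sketch of turning a function signature into a tool schema. It is not the SDK's implementation: build_schema and JSON_TYPES are hypothetical, and it swaps Pydantic's Field for plain strings inside typing.Annotated so it runs on the standard library alone.

```python
import inspect
import json
from typing import Annotated, get_args, get_type_hints

# Hypothetical, deliberately small mapping from Python types to JSON Schema types
JSON_TYPES = {int: "integer", float: "number", str: "string", bool: "boolean"}


def build_schema(fn, name: str, description: str) -> dict:
    """Hypothetical helper. Assumes every parameter is Annotated[type, "description"]."""
    hints = get_type_hints(fn, include_extras=True)
    properties, required = {}, []
    for param in inspect.signature(fn).parameters.values():
        py_type, param_description = get_args(hints[param.name])
        properties[param.name] = {
            "type": JSON_TYPES[py_type],
            "description": param_description,
        }
        # Parameters without a default value must be supplied by the caller
        if param.default is inspect.Parameter.empty:
            required.append(param.name)
    return {
        "name": name,
        "description": description,
        "inputSchema": {"type": "object", "properties": properties, "required": required},
    }


def add_ints(
    a: Annotated[int, "First number to add"],
    b: Annotated[int, "Second number to add"],
) -> int:
    return a + b


schema = build_schema(add_ints, "add_ints", "Add two integers together")
print(json.dumps(schema, indent=2))
```

The schema the SDK produces may include extra fields, but the idea is the same: types come from the hints and descriptions come from the parameter metadata.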

Building the Document Reader Tool

The first tool reads document contents by ID. It takes a document identifier and returns the corresponding content from our in-memory dictionary:

python
@mcp.tool(
    name="read_doc_contents",
    description="Read the contents of a document and return it as a string."
)
def read_document(
    doc_id: str = Field(description="Id of the document to read")
):
    # docs is the in-memory dictionary of document ID -> content
    if doc_id not in docs:
        raise ValueError(f"Doc with id {doc_id} not found")

    return docs[doc_id]

The function includes basic error handling to catch requests for non-existent documents. When Claude calls this tool with a valid document ID, it receives the full document content as a string.
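
For an invalid ID, the exception message can be passed back as an error result instead of crashing the server. The sketch below imitates that flow with a hypothetical call_tool wrapper; the content and isError fields follow the shape of an MCP tool result, but the SDK's exact error wording may differ, and the document text is a placeholder.

```python
# Placeholder store for illustration
docs = {"report.txt": "Placeholder report text."}


def read_document(doc_id: str) -> str:
    if doc_id not in docs:
        raise ValueError(f"Doc with id {doc_id} not found")
    return docs[doc_id]


def call_tool(fn, **arguments) -> dict:
    """Hypothetical wrapper: report either the return value or the exception message."""
    try:
        text, is_error = fn(**arguments), False
    except Exception as exc:
        text, is_error = str(exc), True
    return {"content": [{"type": "text", "text": text}], "isError": is_error}


found = call_tool(read_document, doc_id="report.txt")
missing = call_tool(read_document, doc_id="notes.txt")  # ID not in docs
print(found)
print(missing)
```

This is why a specific message matters: naming the missing ID gives Claude something concrete to correct on its next call.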

Creating the Document Editor Tool

The second tool performs simple find-and-replace operations on documents. It requires three parameters: the document ID, the text to find, and the replacement text:

python
@mcp.tool(
    name="edit_document",
    description="Edit a document by replacing a string in the document's content with a new string."
)
def edit_document(
    doc_id: str = Field(description="Id of the document that will be edited"),
    old_str: str = Field(description="The text to replace. Must match exactly, including whitespace."),
    new_str: str = Field(description="The new text to insert in place of the old text.")
):
    if doc_id not in docs:
        raise ValueError(f"Doc with id {doc_id} not found")
    
    # str.replace returns a new string with every occurrence of old_str swapped out
    docs[doc_id] = docs[doc_id].replace(old_str, new_str)

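This implementation uses Python's built-in string replace method, which requires an exact match, including whitespace and case. It replaces every occurrence of the text and leaves the document unchanged, without raising an error, if there is no match. The tool then stores the resulting string back in our dictionary under the same ID.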
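
Because replace changes all matches and stays silent when there are none, you may want a stricter variant. This is a minimal sketch, not part of the lesson's project: edit_document_strict is a hypothetical name, the document text is a placeholder, and requiring exactly one match is an assumed policy.

```python
# Placeholder store for illustration
docs = {"report.txt": "Status: draft. Owner: team A. Reviewer: team A."}


def edit_document_strict(doc_id: str, old_str: str, new_str: str) -> str:
    """Hypothetical variant: only edit when old_str appears exactly once."""
    if doc_id not in docs:
        raise ValueError(f"Doc with id {doc_id} not found")

    # Count non-overlapping matches before changing anything
    matches = docs[doc_id].count(old_str)
    if matches != 1:
        raise ValueError(f"Expected exactly 1 match, found {matches}")

    docs[doc_id] = docs[doc_id].replace(old_str, new_str)
    return f"Updated {doc_id}"


print(edit_document_strict("report.txt", "draft", "final"))
```

Returning a short confirmation and rejecting ambiguous matches tells Claude whether the edit did what it intended.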

Key Benefits of the SDK Approach

  • No manual JSON schema writing required
  • Type hints provide automatic parameter validation
  • Field descriptions help Claude understand tool usage
  • Errors are ordinary Python exceptions, which the SDK reports back as tool errors
  • Tool registration happens automatically through decorators
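
Two of these benefits, decorator registration and type-based validation, can be sketched in a few lines of plain Python. This is a toy model rather than the SDK's code: tool, registry, and dispatch are hypothetical names, and a strict isinstance check stands in for Pydantic validation, which can also convert compatible values.

```python
from typing import Callable, get_type_hints

# Hypothetical registry: tool name -> function
registry: dict[str, Callable] = {}


def tool(name: str):
    """Hypothetical decorator: record the function and return it unchanged."""
    def register(fn: Callable) -> Callable:
        registry[name] = fn
        return fn
    return register


def dispatch(name: str, arguments: dict):
    """Hypothetical dispatcher: check arguments against type hints, then call the tool."""
    fn = registry[name]
    hints = get_type_hints(fn)
    for key, value in arguments.items():
        if not isinstance(value, hints[key]):
            raise TypeError(f"{key} must be {hints[key].__name__}")
    return fn(**arguments)


@tool(name="add_ints")
def tool_fn(a: int, b: int) -> int:
    return a + b


print(dispatch("add_ints", {"a": 2, "b": 3}))  # 5
```

Since this decorator hands back the original function, tool_fn can still be called directly in a unit test.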

The MCP Python SDK turns tool creation from a schema-writing exercise into writing ordinary Python functions. Your tools become easier to maintain and test, while Claude still gets the names, descriptions, and parameter types it needs to use them effectively.