Environment inspection

Lesson 652 min

On its own, Claude operates blind: it cannot know the result of an action unless it can observe the environment afterward. Giving Claude that ability is called environment inspection, and it is crucial for building effective AI agents.

Why Environment Inspection Matters

Think about Claude's perspective when it uses computer tools. When it clicks a button or types text, the interface changes, but Claude doesn't inherently know how. The same click might navigate to a new page or open a menu. If Claude can't "see" what happened, it can't tell whether the action succeeded or plan its next move.

[Figure: A computer tool call types "Did you read @", and the returned screenshot shows "Did you re" in a browser text box.]

This is why computer use tools automatically return a screenshot after each action. Claude uses these snapshots to understand the new state of the environment and gauge its progress on the task.
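
Here is a minimal sketch of that act-then-observe loop. It assumes a hypothetical TextBox class in place of a real browser, and its observe method returns plain text in place of a screenshot. The limit on characters per action is also an assumption, chosen only so that the first attempt comes back incomplete. None of these names belong to a real computer use API.

```python
class TextBox:
    """Hypothetical stand-in for a browser text box."""

    def __init__(self, max_chars_per_action: int) -> None:
        # Assumption: the box accepts only this many characters per action.
        self.max_chars_per_action = max_chars_per_action
        self.contents = ""

    def type_text(self, text: str) -> None:
        # Returns nothing, so the caller learns nothing from the action itself.
        self.contents += text[: self.max_chars_per_action]

    def observe(self) -> str:
        # Plays the role of the screenshot returned after an action.
        return self.contents


def type_and_verify(box: TextBox, target: str, max_attempts: int = 5) -> list[str]:
    """Type target into box, observing after each action; return the observations."""
    observations: list[str] = []
    seen = box.observe()
    for _ in range(max_attempts):
        if not target.startswith(seen):
            raise RuntimeError(f"unexpected contents: {seen!r}")
        # Plan the next action from the observed state: type only what is missing.
        box.type_text(target[len(seen):])
        seen = box.observe()
        observations.append(seen)
        if seen == target:
            return observations
    raise RuntimeError(f"gave up with contents: {seen!r}")


print(type_and_verify(TextBox(max_chars_per_action=10), "Did you read @"))
# ['Did you re', 'Did you read @']
```

Without the call to observe, the loop would assume the first attempt worked. In a real interface, partial text could also mean the page is still rendering or the box is too narrow to show everything, so taking another screenshot before retyping is often the safer move.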

Reading Before Writing

The same principle applies to file operations. Before Claude modifies code, it needs to read what the file currently contains. This might seem obvious, but many developers overlook this step when building agents.

[Figure: In a terminal, Claude reads 31 lines of main.py, then updates the file with 5 added lines that define an "/items" route returning items.]

In this example, Claude reads main.py to learn its current structure before adding the new route. This inspection step helps prevent errors and keeps the change consistent with the existing code.
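
A minimal sketch of the read-before-write pattern might look like this. The contents of main.py, the FastAPI-style decorator, and the add_route helper are all assumptions for illustration, not the code from the screenshot. The file is only parsed, never imported, so no web framework is needed to run it.

```python
import ast
import tempfile
from pathlib import Path

# Hypothetical route; assumes a FastAPI-style object named "app".
ITEMS_ROUTE = '''

@app.get("/items")
def list_items():
    return {"items": []}
'''


def add_route(path: Path, route: str, snippet: str) -> bool:
    """Hypothetical helper: append snippet to path unless route is already there."""
    # Inspect first: read the file as it exists right now.
    source = path.read_text(encoding="utf-8")

    # Skip the edit if the route string already appears in either quote style.
    if f'"{route}"' in source or f"'{route}'" in source:
        return False

    # The snippet refers to "app", so confirm a top-level assignment defines it.
    defines_app = any(
        isinstance(node, ast.Assign)
        and any(isinstance(t, ast.Name) and t.id == "app" for t in node.targets)
        for node in ast.parse(source).body
    )
    if not defines_app:
        raise ValueError(f"{path.name} has no top-level 'app' assignment")

    # Confirm the edited text is still valid Python before writing it.
    updated = source.rstrip("\n") + "\n" + snippet
    ast.parse(updated)
    path.write_text(updated, encoding="utf-8")
    return True


with tempfile.TemporaryDirectory() as tmp:
    main_py = Path(tmp) / "main.py"
    # Hypothetical starting contents for main.py.
    main_py.write_text(
        "from fastapi import FastAPI\n\napp = FastAPI()\n", encoding="utf-8"
    )
    print(add_route(main_py, "/items", ITEMS_ROUTE))  # True
    print(add_route(main_py, "/items", ITEMS_ROUTE))  # False
```

The second call changes nothing because the read step finds the route already in place. Appending at the end of the file is a simplification: an agent that has read the file can choose a better spot, such as next to the existing routes.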

Practical Applications

Environment inspection is especially valuable in multi-step workflows, where an unnoticed error in one step carries into the next. Consider an agent that creates videos and posts them to social media. The agent might need to:

  • Generate video content using various tools
  • Verify the output quality and timing
  • Check that audio and visual elements align correctly
  • Confirm successful posting to social platforms
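
One way to structure such a workflow is to pair every action with a check and stop at the first check that fails. This is a sketch with stubbed actions: the Step class, the step names, the durations, and the 0.5 second tolerance are all hypothetical values chosen for illustration.

```python
from dataclasses import dataclass
from typing import Callable


@dataclass
class Step:
    """Hypothetical pairing of an action with the check that inspects its result."""

    name: str
    act: Callable[[dict], None]
    check: Callable[[dict], bool]


def run_workflow(steps: list[Step], state: dict) -> tuple[list[str], str]:
    """Return (names of steps that passed, name of the failed step or "")."""
    passed: list[str] = []
    for step in steps:
        step.act(state)
        # Inspect the result before moving on to the next action.
        if not step.check(state):
            return passed, step.name
        passed.append(step.name)
    return passed, ""


TARGET_SECONDS = 30.0  # Assumed target length.
TOLERANCE = 0.5  # Assumed acceptable difference, in seconds.

# Each action is a stub that records a made-up result in the shared state.
steps = [
    Step(
        "generate video",
        act=lambda s: s.update(video_seconds=30.2),
        check=lambda s: abs(s["video_seconds"] - TARGET_SECONDS) <= TOLERANCE,
    ),
    Step(
        "add audio",
        act=lambda s: s.update(audio_seconds=33.0),
        check=lambda s: abs(s["audio_seconds"] - s["video_seconds"]) <= TOLERANCE,
    ),
    Step(
        "post",
        act=lambda s: s.update(posted=True),
        check=lambda s: s.get("posted", False),
    ),
]

print(run_workflow(steps, {}))
# (['generate video'], 'add audio')
```

The audio track runs longer than the video, so the workflow stops before the posting step. That ordering matters because a bad render is easy to redo, while a public post is much harder to take back.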

System Prompts for Inspection

You can guide Claude to inspect its environment through system prompts. For a video creation agent, you might include instructions like:

  • Use the bash tool to run whisper.cpp and generate caption files with timestamps to verify dialog placement
  • Use FFmpeg to extract screenshots from the video at regular intervals to confirm visual quality
  • Check file sizes and formats before attempting uploads
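
As a rough sketch, those instructions could be written into a system prompt, with small helpers for the checks that don't need judgment. The prompt wording, the five second interval, the size limit, the allowed extensions, and both helper names are assumptions, not requirements of any platform. The FFmpeg command is only built here, not run.

```python
import tempfile
from pathlib import Path

# Hypothetical wording; adapt it to your own agent and tools.
SYSTEM_PROMPT = """\
You create short videos and post them to social media.
After rendering a video, inspect it before you upload:
1. Use the bash tool to run whisper.cpp and generate a caption file with
   timestamps. Verify that each line of dialog is placed correctly.
2. Use FFmpeg to extract a screenshot every 5 seconds and review each one.
3. Check the file size and format.
If any check fails, fix the problem and run the checks again.
"""


def screenshot_command(video: str, pattern: str, every_seconds: int) -> list[str]:
    """Hypothetical helper: build an FFmpeg command for one frame per interval."""
    return ["ffmpeg", "-i", video, "-vf", f"fps=1/{every_seconds}", pattern]


def upload_problems(video: Path, max_bytes: int, suffixes: set[str]) -> list[str]:
    """Hypothetical helper: list reasons the file should not be uploaded yet."""
    if not video.is_file():
        return ["file does not exist"]
    problems = []
    # Checks the extension only, not the actual container or codec.
    if video.suffix.lower() not in suffixes:
        problems.append(f"unsupported extension: {video.suffix}")
    size = video.stat().st_size
    if size == 0:
        problems.append("file is empty")
    elif size > max_bytes:
        problems.append(f"file is too large: {size} bytes")
    return problems


print(" ".join(screenshot_command("clip.mp4", "frame_%03d.png", 5)))
# ffmpeg -i clip.mp4 -vf fps=1/5 frame_%03d.png

with tempfile.TemporaryDirectory() as tmp:
    clip = Path(tmp) / "clip.avi"
    clip.touch()  # An empty file stands in for a failed render.
    # Assumed limits: 100 MB and two allowed extensions.
    print(upload_problems(clip, 100_000_000, {".mp4", ".mov"}))
    # ['unsupported extension: .avi', 'file is empty']
```

Returning a list of specific problems, rather than a bare pass or fail, gives Claude something concrete to act on when the result comes back.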

These inspection steps help Claude catch errors early and confirm that the final output meets expectations. Building environment inspection into your agents makes them more reliable: they can notice an unexpected result and correct it instead of building on it.
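
To show what catching an error early can look like, this sketch compares caption timestamps with the times a script expects each line to start. It assumes the captions are in SRT format. The sample captions, the script, the one second tolerance, and both function names are hypothetical.

```python
import re

# Matches the start time of an SRT timing line: HH:MM:SS,mmm --> HH:MM:SS,mmm
START_TIME = re.compile(r"(\d+):(\d{2}):(\d{2}),(\d{3}) --> ")


def parse_cues(srt: str) -> list[tuple[float, str]]:
    """Hypothetical helper: return (start time in seconds, text) for each caption."""
    cues = []
    for block in re.split(r"\n\s*\n", srt.strip()):
        lines = block.splitlines()
        for i, line in enumerate(lines):
            match = START_TIME.match(line)
            if match:
                hours, minutes, seconds, millis = map(int, match.groups())
                start = hours * 3600 + minutes * 60 + seconds + millis / 1000
                cues.append((start, " ".join(lines[i + 1:]).strip()))
                break
    return cues


def placement_errors(
    cues: list[tuple[float, str]],
    script: list[tuple[float, str]],
    tolerance: float = 1.0,  # Assumed acceptable drift, in seconds.
) -> list[str]:
    """Hypothetical helper: report script lines that are missing or mistimed."""
    errors = []
    for expected, phrase in script:
        # Use the first caption containing the phrase, ignoring case.
        start = next((t for t, text in cues if phrase.lower() in text.lower()), None)
        if start is None:
            errors.append(f"{phrase!r} not found")
        elif abs(start - expected) > tolerance:
            errors.append(f"{phrase!r} starts at {start:.1f}s, expected {expected:.1f}s")
    return errors


# Made-up captions and script, for illustration only.
CAPTIONS = """\
1
00:00:00,500 --> 00:00:02,000
Welcome to the channel.

2
00:00:09,000 --> 00:00:11,000
Here is the demo.
"""
SCRIPT = [(0.0, "welcome to the channel"), (5.0, "here is the demo")]

print(placement_errors(parse_cues(CAPTIONS), SCRIPT))
# ["'here is the demo' starts at 9.0s, expected 5.0s"]
```

Substring matching is the simplest option and would miss a line that was transcribed slightly differently or split across two captions, so a real agent might need a looser comparison.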

Remember: follow every action an agent takes with some form of inspection to confirm it had the intended result.