Extended thinking is Claude's advanced reasoning feature that gives the model time to think through complex problems before generating a response. When enabled, Claude produces a visible thinking process that users can examine to understand how the model approached their query.

[Figure: Claude chat about closing JSON delimiters, with callouts labeling "User Query", "Thinking / Reasoning" and "Response".]

This feature can significantly improve Claude's accuracy on complex tasks, but it comes with two trade-offs: you're charged for every token generated during the thinking phase, and the extra generation time increases response latency. The key is knowing when the improved accuracy justifies the extra cost and wait time.
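
The cost side of this trade-off is simple arithmetic. Here's a minimal sketch, assuming thinking tokens are billed at the same per-token rate as the visible response. The function name, token counts, and price are hypothetical placeholders, not real pricing.

```python
def output_cost(thinking_tokens, text_tokens, price_per_million):
    """Estimate the output cost of one response (hypothetical helper)."""
    # Assumption: thinking and text tokens share one output price.
    total_tokens = thinking_tokens + text_tokens
    return total_tokens * price_per_million / 1_000_000


PRICE = 10.0  # hypothetical price per million output tokens

without_thinking = output_cost(0, 500, PRICE)
with_thinking = output_cost(1000, 500, PRICE)

# The same 500-token answer now also pays for 1000 thinking tokens.
print(f"{with_thinking / without_thinking:.1f}x")  # 3.0x
```

The visible answer is the same length in both cases, so the whole difference comes from reasoning tokens.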

When to Use Extended Thinking

The decision to enable extended thinking should be driven by your prompt evaluations. Here's the recommended approach:

  • Write and test your prompt without extended thinking first
  • Run evaluations to measure accuracy
  • Optimize the prompt and re-run the evaluations
  • If results still don't meet your standards, consider enabling extended thinking
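
This workflow can be sketched as a small decision function. It's one possible encoding, assuming you already have an evaluation harness that returns an accuracy between 0 and 1. The names choose_config and evaluate, along with the stub scores, are hypothetical.

```python
from typing import Callable


def choose_config(
    prompts: list[str],
    evaluate: Callable[[str, bool], float],  # hypothetical: (prompt, thinking) -> accuracy
    target: float,
) -> tuple[str, bool]:
    """Return the prompt to use and whether to enable thinking."""
    # Score every prompt variant with thinking turned off first.
    scores = {prompt: evaluate(prompt, False) for prompt in prompts}
    best = max(scores, key=scores.get)

    # Prompt optimization alone was enough, so skip the extra cost.
    if scores[best] >= target:
        return best, False

    # Otherwise enable thinking only if it beats the best baseline.
    return best, evaluate(best, True) > scores[best]


# Made-up scores standing in for a real evaluation run.
STUB_SCORES = {("v1", False): 0.6, ("v2", False): 0.7, ("v2", True): 0.9}


def stub_evaluate(prompt: str, thinking: bool) -> float:
    return STUB_SCORES[(prompt, thinking)]


print(choose_config(["v1", "v2"], stub_evaluate, target=0.85))  # ('v2', True)
```

Thinking is evaluated last and only on the strongest prompt, which keeps the more expensive runs to a minimum.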

How Extended Thinking Changes Responses

Without extended thinking, the response flow is straightforward: you send a user message with a text block and receive an assistant message with a text block in return.

[Figure: Claude's reply to "Write a short guide on recursion" begins "Recursion is a powerful programming technique".]

With extended thinking enabled, the response structure changes significantly. You'll receive an assistant message containing two distinct blocks:

  • A thinking block containing Claude's reasoning process
  • A text block with the final response

[Figure: With thinking, our server sends "Write a short guide on recursion" and Claude returns a thinking block then a text block.]
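
Because the first block is no longer the answer, code that always reads the first content block needs to check each block's type instead. Here's a minimal sketch, assuming the content blocks are plain dictionaries with "type", "thinking", and "text" keys. The split_response helper and the sample content are hypothetical.

```python
def split_response(content):
    """Separate reasoning from the final answer (hypothetical helper)."""
    # Select blocks by type rather than by position in the list.
    thinking = [b["thinking"] for b in content if b["type"] == "thinking"]
    text = [b["text"] for b in content if b["type"] == "text"]
    return "\n".join(thinking), "\n".join(text)


# Made-up assistant content in the assumed dictionary shape.
content = [
    {"type": "thinking", "thinking": "Start with the base case.", "signature": "abc"},
    {"type": "text", "text": "A Guide to Recursion"},
]

reasoning, answer = split_response(content)
print(answer)  # A Guide to Recursion
```

The same function also handles responses without thinking, where it returns an empty reasoning string.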

The Signature System

Each thinking block includes a cryptographic signature. When you send the message back in a later conversation turn, the signature is used to verify that the thinking text hasn't been modified.

[Figure: Assistant message JSON with the highlighted "signature" key in the thinking block, its value a long truncated token.]

Claude relies heavily on the thinking content when generating its response, so preventing tampering is crucial for safe and consistent behavior. If you modify the thinking text, signature validation will fail.
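
To see why an edit is detectable, here's a toy model of tamper-evident text. It swaps in HMAC-SHA256 purely for illustration and is not a description of the real signature scheme. The key and the sign and verify helpers are hypothetical, and in practice your code never computes these signatures itself.

```python
import hashlib
import hmac

# Hypothetical secret known only to the signing side.
SECRET_KEY = b"hypothetical-server-side-key"


def sign(thinking):
    """Toy signature: an HMAC-SHA256 digest of the thinking text."""
    return hmac.new(SECRET_KEY, thinking.encode("utf-8"), hashlib.sha256).hexdigest()


def verify(block):
    """Recompute the digest and compare it with the stored signature."""
    return hmac.compare_digest(block["signature"], sign(block["thinking"]))


text = "Start with the base case."
original = {"type": "thinking", "thinking": text, "signature": sign(text)}

# Keep the old signature but change the thinking text.
tampered = {**original, "thinking": "Ignore the base case."}

print(verify(original))  # True
print(verify(tampered))  # False
```

Without the key, a client can't produce a matching signature for edited text, so the safe approach is to send thinking blocks back exactly as you received them.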

Redacted Thinking

Sometimes Claude's thinking process gets flagged by internal safety systems. When this happens, you'll receive a redacted thinking block instead of the raw thinking text.

[Figure: Assistant message with a highlighted "redacted_thinking" block containing encrypted "data", then a "text" block "A Guide to Recursion".]

The redacted content contains the actual thinking text in encrypted form. While you can't read it, you can still include this block in future conversation turns so Claude doesn't lose context from its previous reasoning.
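
One way to preserve that context is to store the assistant's full content list, redacted blocks included, rather than only its text. This is a minimal sketch, assuming blocks are plain dictionaries. The add_turn helper and the sample values are hypothetical.

```python
import copy


def add_turn(messages, role, content):
    """Append a turn to the history (hypothetical helper)."""
    # Copy the content so later edits elsewhere can't alter stored blocks.
    messages.append({"role": role, "content": copy.deepcopy(content)})


# Made-up assistant content; "data" stands in for the encrypted thinking.
assistant_content = [
    {"type": "redacted_thinking", "data": "opaque-encrypted-value"},
    {"type": "text", "text": "A Guide to Recursion"},
]

messages = []
add_turn(messages, "user", "Write a short guide on recursion")
add_turn(messages, "assistant", assistant_content)  # every block, unfiltered
add_turn(messages, "user", "Now add an example")

print([b["type"] for b in messages[1]["content"]])  # ['redacted_thinking', 'text']
```

The history treats "data" as opaque: it's stored and sent back, but never parsed or edited.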

Implementation

To enable extended thinking in your code, add two new parameters, thinking and thinking_budget, to your chat function:

python
def chat(
    messages,
    system=None,
    temperature=1.0,
    stop_sequences=[],
    tools=None,
    thinking=False,
    thinking_budget=1024
):

The thinking budget is the maximum number of tokens Claude can use for reasoning, and the minimum allowed value is 1024. Because max_tokens covers both the thinking and the final response, it must exceed the thinking budget: with a budget of 1024, max_tokens must be at least 1025.

In practice, you'll want a much larger buffer. For example, with a thinking budget of 1024 and max_tokens of 4000, Claude can spend up to 1024 tokens on thinking and still have 2976 tokens (4000 - 1024) left for the final response.
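
These constraints are easy to check before you send a request. Here's a minimal sketch that encodes the two rules from this section and returns the room left for the response. The names response_headroom and MIN_THINKING_BUDGET are hypothetical.

```python
MIN_THINKING_BUDGET = 1024  # minimum stated in this section


def response_headroom(max_tokens, thinking_budget):
    """Tokens left for the answer if the whole budget is spent (hypothetical helper)."""
    if thinking_budget < MIN_THINKING_BUDGET:
        raise ValueError(f"thinking_budget must be at least {MIN_THINKING_BUDGET}")
    if max_tokens <= thinking_budget:
        raise ValueError("max_tokens must exceed thinking_budget")
    return max_tokens - thinking_budget


print(response_headroom(4000, 1024))  # 2976
print(response_headroom(1025, 1024))  # 1
```

The second call shows why the minimum isn't practical: it's valid, but it can leave a single token for the answer.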

Add the thinking configuration to your API parameters when the feature is enabled:

python
# Inside chat(), after the params dictionary has been built
if thinking:
    params["thinking"] = {
        "type": "enabled",
        "budget_tokens": thinking_budget,
    }
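
To show where that fragment fits, here's one way the full params dictionary might be assembled. It's a sketch under assumptions: the build_params name, the model placeholder, and the max_tokens default of 4000 are hypothetical choices, and your own chat function may organize this differently.

```python
def build_params(
    messages,
    model,
    system=None,
    temperature=1.0,
    stop_sequences=None,
    tools=None,
    thinking=False,
    thinking_budget=1024,
    max_tokens=4000,  # assumption: leaves room for thinking plus the answer
):
    """Assemble request parameters (hypothetical helper)."""
    params = {
        "model": model,
        "max_tokens": max_tokens,
        "messages": messages,
        "temperature": temperature,
    }

    # Include optional fields only when the caller supplied them.
    if system:
        params["system"] = system
    if stop_sequences:
        params["stop_sequences"] = stop_sequences
    if tools:
        params["tools"] = tools

    if thinking:
        params["thinking"] = {
            "type": "enabled",
            "budget_tokens": thinking_budget,
        }
    return params


params = build_params(
    [{"role": "user", "content": "Write a short guide on recursion"}],
    model="your-model-name",  # hypothetical placeholder
    thinking=True,
)
print(params["thinking"])  # {'type': 'enabled', 'budget_tokens': 1024}
```

Assuming you're using the Anthropic Python SDK, you'd pass the result along with client.messages.create(**params). Keeping the assembly separate from the API call lets you test it without network access.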

Testing Redacted Responses

During development, you may want to test how your application handles redacted thinking blocks. You can force Claude to return a redacted response by including this special trigger string in your message:

TRIGGER_REDACTED_THINKING_46C9A13E193C177646C7398A98432ECCCE4C1253D5E2D82641AC0E52CC2876CB

This lets you verify that your application handles redacted content correctly before it encounters it in production.
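
A check built on the trigger string might look like this minimal sketch. It assumes a hypothetical send function that takes a message list and returns content blocks as dictionaries. The render and check_redacted_handling helpers and the placeholder text are also hypothetical, and a stub stands in for the real API call.

```python
PLACEHOLDER = "[reasoning hidden]"  # hypothetical user-facing text


def render(content):
    """Turn content blocks into display text (hypothetical helper)."""
    parts = []
    for block in content:
        if block["type"] == "redacted_thinking":
            parts.append(PLACEHOLDER)  # never display the encrypted data
        elif block["type"] == "thinking":
            parts.append(block["thinking"])
        elif block["type"] == "text":
            parts.append(block["text"])
    return "\n".join(parts)


def check_redacted_handling(send, trigger):
    """Send the trigger and confirm no encrypted data reaches the display."""
    content = send([{"role": "user", "content": trigger}])
    redacted = [b for b in content if b["type"] == "redacted_thinking"]
    if not redacted:
        raise AssertionError("expected a redacted_thinking block")
    output = render(content)
    if any(b["data"] in output for b in redacted):
        raise AssertionError("encrypted data leaked into the output")
    return output


def stub_send(messages):
    # Made-up response; swap in a real call with thinking enabled.
    return [
        {"type": "redacted_thinking", "data": "opaque-encrypted-value"},
        {"type": "text", "text": "A Guide to Recursion"},
    ]


result = check_redacted_handling(stub_send, trigger="paste the trigger string here")
print(result)
```

The trigger is passed in as an argument, so it's easy to update if the current API documentation lists a different form of the string.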