Claude Academy
Quiz 9 of 9 · Claude with Google Cloud's Vertex AI
Final assessment quiz
Quiz 9 · 20 min

Accessing Claude with the API
  Accessing the API
  Vertex AI setup
  Making a request
  Multi-turn conversations
  System prompts
  Temperature
  Response streaming
  Controlling model output
  Structured data
  Quiz on accessing Claude with the API

Prompt evaluation
  Prompt evaluation
  A typical eval workflow
  Generating test datasets
  Running the eval
  Model-based grading
  Code-based grading
  Quiz on prompt evaluation

Prompt engineering techniques
  Prompt engineering
  Being clear and direct
  Being specific
  Structure with XML tags
  Providing examples
  Quiz on prompt engineering techniques

Tool use with Claude
  Introducing tool use
  Project overview
  Tool functions
  Tool schemas
  Handling message blocks
  Sending tool results
  Multi-turn conversations with tools
  Implementing multiple turns
  Using multiple tools
  The batch tool
  Tools for structured data
  The text edit tool
  The web search tool
  Quiz on tool use with Claude

Retrieval Augmented Generation
  Introducing Retrieval Augmented Generation
  Text chunking strategies
  Text embeddings
  The full RAG flow
  Implementing the RAG flow
  BM25 lexical search
  A multi-index RAG pipeline
  Reranking results
  Contextual retrieval
  Quiz on Retrieval Augmented Generation

Features of Claude
  Extended thinking
  Image support
  Citations
  Prompt caching
  Rules of prompt caching
  Prompt caching in action
  Quiz on features of Claude

Model Context Protocol
  Introducing MCP
  MCP clients
  Project setup
  Defining tools with MCP
  The server inspector
  Implementing a client
  Defining resources
  Accessing resources
  Defining prompts
  Prompts in the client
  MCP review
  Quiz on Model Context Protocol

Agents and workflows
  Agents and workflows
  Parallelization workflows
  Chaining workflows
  Routing workflows
  Agents and tools
  Environment inspection
  Workflows vs. agents
  Quiz on agents and workflows

Final assessment
  Final assessment quiz

Completion badge