Generating test datasets

Lesson 12 · 15 min

Building a custom prompt evaluation workflow starts with writing an initial prompt and then generating test data to measure how well it performs. Let's walk through setting up an evaluation system for a prompt that helps users write AWS-specific code.

Setting Up the Goal

Our prompt needs to assist users in writing three specific types of output for AWS use cases:

  • Python code
  • JSON configuration files
  • Regular expressions

The key requirement: when a user asks for help with a task, the response should contain only the output in one of these formats, with no extra explanations, headers, or footers.
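To see why this matters, here is a minimal sketch for the JSON case, assuming the response is passed straight to a parser. The is_clean_json helper and both sample responses are hypothetical, made up only to illustrate the difference.

```python
import json


def is_clean_json(output):
    """Hypothetical helper: True only if the entire output parses as JSON."""
    try:
        json.loads(output)
    except json.JSONDecodeError:
        return False
    return True


# Made-up responses: the same JSON object, with and without surrounding prose
clean = '{"Region": "us-east-1"}'
wrapped = 'Here is your config:\n{"Region": "us-east-1"}\nLet me know if you need changes.'

print(is_clean_json(clean))    # True
print(is_clean_json(wrapped))  # False
```

A single friendly sentence around otherwise correct JSON is enough to make the whole response unparseable.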

[Figure: The goal, input, and output for the AWS code prompt, along with the prompt labeled Prompt v1, which is shown in the code below.]

Here's our initial prompt template:

python
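# Example task; during evaluation, this value comes from each dataset entry
task = "Create a Python function to extract the AWS account ID from an ARN"

prompt = f"""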
Please provide a solution to the following task:
{task}
"""

Creating an Evaluation Dataset

An evaluation dataset contains inputs that we'll feed into our prompt to test its performance. For our case, we need an array of JSON objects where each object has a "task" property describing what we want Claude to accomplish.

[Figure: A JSON array of task objects, such as "Create a Python function to extract the AWS account ID from an ARN", followed by many more.]
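As a rough sketch of how the dataset and the prompt fit together, the example here parses a two-entry array and fills the Prompt v1 template once per entry. Both tasks come from this lesson; the build_prompt wrapper is a hypothetical name introduced for illustration.

```python
import json

# A tiny dataset in the expected shape: an array of objects with a "task" property
raw_dataset = """
[
    {"task": "Create a Python function to extract the AWS account ID from an ARN"},
    {"task": "Write a JSON configuration for an AWS Lambda function"}
]
"""


def build_prompt(task):
    """Hypothetical wrapper that fills the Prompt v1 template with one task."""
    return f"""
Please provide a solution to the following task:
{task}
"""


dataset = json.loads(raw_dataset)

# One filled-in prompt per test case
prompts = [build_prompt(case["task"]) for case in dataset]
print(len(prompts))  # 2
```

Each filled-in prompt becomes one request to Claude, so every entry you add to the dataset is one more test of the same template.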

You can create datasets in two ways:

  • Assemble them manually
  • Generate them automatically using Claude

For automatic generation, a faster model like Haiku is a good fit, since we're producing short test inputs rather than production output.

Generating Test Data with Code

Let's build a function that asks Claude to generate test cases for us. Its prompt spells out the kinds of AWS-related tasks we want, the output format, and how many tasks to produce.

[Figure: A notebook cell that imports json and defines generate_dataset with the prompt shown in the code below.]

Here's the core function structure:

python
import json


def generate_dataset():
    # Describe the dataset we want, show its shape, and limit the scope of each task
    prompt = """
    Generate an evaluation dataset for a prompt evaluation. The dataset will be used to evaluate prompts
    that generate Python, JSON, or Regex specifically for AWS-related tasks. Generate an array of objects,
    each representing a task that requires Python, JSON, or a Regex to complete.
    
    Example output:
    ```json
    [
        {
            "task": "Description of task",
        },
        ...additional
    ]
    ```
    
    * Focus on tasks that can be solved by writing a single Python function, a single JSON object, or a single regex
    * Focus on tasks that do not require writing much code
    
    Please generate 3 objects.
    """

Implementing the Generation Logic

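To get clean JSON output from Claude, we'll combine pre-filling with a stop sequence. These lines continue the body of generate_dataset and assume the add_user_message, add_assistant_message, and chat helpers are already defined in your notebook: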

python
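    messages = []
    add_user_message(messages, prompt)
    # Pre-fill the reply with an opening fence so Claude continues directly with JSON
    add_assistant_message(messages, "```json")
    # Stop generating when Claude reaches the closing fence
    text = chat(messages, stop_sequences=["```"])
    return json.loads(text)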

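Because the assistant turn already begins with an opening JSON fence, Claude continues directly with the JSON instead of an introduction, and the stop sequence ends generation at the closing markdown fence. The text in between can go straight to json.loads, which raises an error if the JSON itself is malformed.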
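Here is a minimal offline sketch of the same flow. The bodies of the two message helpers are assumptions about how they might look, and fake_chat is a hypothetical stand-in for chat that returns a canned reply rather than calling Claude, so you can see exactly what the stop sequence removes.

```python
import json

FENCE = "`" * 3  # The markdown code fence: three backticks


def add_user_message(messages, text):
    # Assumed implementation: append a user turn
    messages.append({"role": "user", "content": text})


def add_assistant_message(messages, text):
    # Assumed implementation: append an assistant turn (used here as the pre-fill)
    messages.append({"role": "assistant", "content": text})


def fake_chat(messages, stop_sequences=()):
    """Hypothetical stand-in for chat(): ignores messages and returns a canned reply."""
    # Made-up continuation of the pre-fill: JSON, closing fence, then commentary
    text = (
        '\n[{"task": "Write a JSON configuration for an AWS Lambda function"}]\n'
        + FENCE
        + "\nLet me know if you need more tasks."
    )
    # Mimic stop sequences by dropping each one and everything after it
    for stop in stop_sequences:
        text = text.split(stop, 1)[0]
    return text


messages = []
add_user_message(messages, "Generate an evaluation dataset.")
add_assistant_message(messages, FENCE + "json")

text = fake_chat(messages, stop_sequences=[FENCE])
dataset = json.loads(text)
print(dataset[0]["task"])  # Write a JSON configuration for an AWS Lambda function
```

Calling fake_chat without the stop sequence leaves the closing fence and the trailing commentary in the text, and json.loads then fails.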

Testing and Saving the Dataset

After running the generation function, you should get back realistic test cases like:

  • Create a Python function to extract the AWS region from an ARN
  • Write a JSON configuration for an AWS Lambda function
  • Develop a regular expression to validate an AWS S3 bucket name

[Figure: Notebook output with the three tasks in full, such as validating an S3 bucket name that is lowercase, alphanumeric, and 3-63 characters long.]
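Before saving, it can help to confirm that the parsed result has the shape we asked for. This is a small sketch, assuming the only rule is a list of objects that each have a non-empty "task" string; is_valid_dataset is a hypothetical helper, not part of the lesson's notebook.

```python
def is_valid_dataset(dataset):
    """Hypothetical check: a non-empty list of dicts, each with a non-empty "task" string."""
    if not isinstance(dataset, list) or not dataset:
        return False
    return all(
        isinstance(case, dict)
        and isinstance(case.get("task"), str)
        and case["task"].strip() != ""
        for case in dataset
    )


# The three example tasks from this section, in the expected shape
sample = [
    {"task": "Create a Python function to extract the AWS region from an ARN"},
    {"task": "Write a JSON configuration for an AWS Lambda function"},
    {"task": "Develop a regular expression to validate an AWS S3 bucket name"},
]

print(is_valid_dataset(sample))                 # True
print(is_valid_dataset([{"name": "no task"}]))  # False
```

This only checks structure, so it's still worth reading the tasks yourself to see whether they are realistic.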

Save your generated dataset to a file for easy reuse:

python
dataset = generate_dataset()

# Write the test cases to disk; indent=2 keeps the file easy to read
with open("dataset.json", "w") as f:
    json.dump(dataset, f, indent=2)

This creates a dataset.json file in the current working directory (usually your notebook's folder) containing all your test cases, ready for the next steps of your prompt evaluation workflow.
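To reuse the file later, you can read it back with json.load. The sketch here shows the full save-and-load round trip with a one-entry sample dataset; writing to a temporary directory is an assumption made only so the example doesn't overwrite your real dataset.json.

```python
import json
import os
import tempfile

# Sample dataset standing in for the result of generate_dataset()
original = [{"task": "Create a Python function to extract the AWS region from an ARN"}]

# Temporary directory (assumption for this demo) so no real file is overwritten
with tempfile.TemporaryDirectory() as folder:
    path = os.path.join(folder, "dataset.json")

    with open(path, "w") as f:
        json.dump(original, f, indent=2)

    # Read the saved test cases back into a list of dicts
    with open(path) as f:
        loaded = json.load(f)

print(loaded == original)  # True
```

Loading a saved file instead of regenerating the dataset keeps the inputs identical from run to run, so different prompt versions are compared on the same tasks.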