Handling message blocks

Lesson 25 · 7 min

When you give Claude access to tools, its responses take on a new structure. Instead of a single text block, Claude can return multi-block messages that contain both text and tool use requests.

Making Tool-Enabled API Calls

To enable Claude to use tools, you need to include a tools parameter in your API call. Here's how to structure the request:

python
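# Assumes client, model and get_current_datetime_schema are already defined
messages = []
messages.append({
    "role": "user",
    "content": "What is the exact time, formatted as HH:MM:SS?"
})

response = client.messages.create(
    model=model,
    max_tokens=1000,
    messages=messages,
    tools=[get_current_datetime_schema],  # Tools Claude may request
)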

The tools parameter takes a list of tool definitions, one per function Claude can ask your code to call. Each definition has a name, a description, and a JSON schema for the function's inputs.
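
To make that concrete, here is what get_current_datetime_schema and the function behind it look like.

```python
from datetime import datetime


# Formats the current local time with strftime
def get_current_datetime(date_format="%Y-%m-%d %H:%M:%S"):
    if not date_format:
        raise ValueError("date_format cannot be empty")
    return datetime.now().strftime(date_format)


# Tool definition for the tools parameter
get_current_datetime_schema = {
    "name": "get_current_datetime",
    "description": "Returns the current date and time formatted according to the specified format",
    "input_schema": {
        "type": "object",
        "properties": {
            "date_format": {
                "type": "string",
                "description": "A string specifying the format of the returned datetime. Uses Python's strftime format codes.",
                "default": "%Y-%m-%d %H:%M:%S",
            }
        },
        # Empty because the function supplies a default format
        "required": [],
    },
}
```

Giving the schema properties the same names as the function's parameters lets you pass Claude's input straight through as keyword arguments.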

Understanding Multi-Block Messages

When Claude decides to use a tool, it returns an assistant message whose content list can hold several blocks of different types. Your code can no longer assume the response is a single block of text.

[Figure: An assistant message with a Text Block and a ToolUse Block whose input sets date_format to "%H:%M:%S". Blocks are also called "parts".]

A multi-block message typically contains:

  • Text Block - Human-readable text explaining what Claude is doing (like "I can help you find out the current time. Let me find that information for you")
  • ToolUse Block - Instructions for your code about which tool to call and what parameters to use

The ToolUse block includes:

  • An ID for tracking the tool call
  • The name of the function to call (like "get_current_datetime")
  • Input parameters formatted according to your JSON schema
  • The type designation "tool_use"
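
One way to read these fields is to loop over the content list and branch on each block's type. In this sketch, SimpleNamespace objects stand in for the blocks in response.content so the example runs without an API call; the ID value and the split_blocks helper are hypothetical.

```python
from types import SimpleNamespace

# Stand-in for response.content (the ID below is made up)
content = [
    SimpleNamespace(type="text", text="Let me find that information for you."),
    SimpleNamespace(
        type="tool_use",
        id="toolu_example",
        name="get_current_datetime",
        input={"date_format": "%H:%M:%S"},
    ),
]


# Hypothetical helper: separates readable text from tool use requests
def split_blocks(blocks):
    texts, tool_calls = [], []
    for block in blocks:
        if block.type == "text":
            texts.append(block.text)
        elif block.type == "tool_use":
            tool_calls.append(block)
    return texts, tool_calls


texts, tool_calls = split_blocks(content)
for call in tool_calls:
    print(call.id, call.name, call.input)
```

Checking the type field is safer than indexing by position, because it keeps working when a message has no text block or contains more than one tool call.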

Handling Message History with Multi-Block Content

Here's the critical part: Claude doesn't store conversation history between API calls, so you must manage it yourself and resend it with every request. When a response includes tool use, that history has to preserve every block in the content list.

Instead of extracting only the text, append the complete response content:

python
messages.append({
    "role": "assistant",
    "content": response.content
})

This preserves both the text block and the tool use block. The tool use block matters because the tool result you send back later refers to it by its ID.
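
The following sketch compares the two approaches to show what gets lost when you keep only the text. The response object is a SimpleNamespace stand-in, and the ID value and the tool_use_ids helper are hypothetical.

```python
from types import SimpleNamespace

# Stand-in for an API response (the ID below is made up)
response = SimpleNamespace(content=[
    SimpleNamespace(type="text", text="Let me check the time."),
    SimpleNamespace(
        type="tool_use",
        id="toolu_example",
        name="get_current_datetime",
        input={"date_format": "%H:%M:%S"},
    ),
])


# Hypothetical helper: lists the tool use IDs stored in one history entry
def tool_use_ids(message):
    if isinstance(message["content"], str):
        return []  # A plain string carries no blocks
    return [b.id for b in message["content"] if b.type == "tool_use"]


# Keeps only the first block's text, dropping the tool use block
text_only = {"role": "assistant", "content": response.content[0].text}
# Keeps every block
full_content = {"role": "assistant", "content": response.content}

print(tool_use_ids(text_only))     # []
print(tool_use_ids(full_content))  # ['toolu_example']
```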

The Complete Flow

[Figure: Notebook cell showing add_user_message and add_assistant_message, which append dictionaries with "role" and "content" keys, and a chat function.]

The tool usage process follows this pattern:

  1. Send user message with tool schema to Claude
  2. Receive multi-block assistant message (text + tool use)
  3. Extract tool call information and execute the function
  4. Send tool result back to Claude with complete message history
  5. Receive final response from Claude
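
These five steps can be sketched end to end. To keep the example runnable offline, a hypothetical fake_create function stands in for client.messages.create and returns canned responses; its replies, the ID value, and the TOOL_FUNCTIONS lookup table are all assumptions. The sketch handles a single round of tool use.

```python
from datetime import datetime
from types import SimpleNamespace


# Implementation of the tool
def get_current_datetime(date_format="%Y-%m-%d %H:%M:%S"):
    if not date_format:
        raise ValueError("date_format cannot be empty")
    return datetime.now().strftime(date_format)


# Hypothetical lookup table from tool name to Python function
TOOL_FUNCTIONS = {"get_current_datetime": get_current_datetime}


# Hypothetical stand-in for client.messages.create (tools argument omitted)
def fake_create(messages):
    last = messages[-1]["content"]
    if isinstance(last, str):
        # The last message is a plain question, so request the tool
        return SimpleNamespace(stop_reason="tool_use", content=[
            SimpleNamespace(type="text", text="Let me check the time."),
            SimpleNamespace(
                type="tool_use",
                id="toolu_example",
                name="get_current_datetime",
                input={"date_format": "%H:%M:%S"},
            ),
        ])
    # The last message holds a tool result, so answer with it
    answer = f"The time is {last[0]['content']}."
    return SimpleNamespace(
        stop_reason="end_turn",
        content=[SimpleNamespace(type="text", text=answer)],
    )


# Steps 1 and 2: send the question, then store the multi-block reply
messages = [{"role": "user", "content": "What is the exact time?"}]
response = fake_create(messages)
messages.append({"role": "assistant", "content": response.content})

if response.stop_reason == "tool_use":
    # Step 3: run each requested tool and wrap its output in a tool_result block
    results = [
        {
            "type": "tool_result",
            "tool_use_id": block.id,  # Links the result to its request
            "content": TOOL_FUNCTIONS[block.name](**block.input),
        }
        for block in response.content
        if block.type == "tool_use"
    ]
    # Steps 4 and 5: send the results with the full history, store the answer
    messages.append({"role": "user", "content": results})
    response = fake_create(messages)
    messages.append({"role": "assistant", "content": response.content})

for block in response.content:
    if block.type == "text":
        print(block.text)
```

Note that the tool result travels in a message with the "user" role, even though your code produced it.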

At each step, every message must be added to the history with its blocks intact. Tool-enabled conversations use more complex message formats, but the principle is unchanged: always send the complete message history.

Updating Helper Functions

If you've been using helper functions like add_user_message and add_assistant_message, you'll need to update them to handle multi-block content. Your current versions likely accept only a single string of text; they now also need to accept a list of blocks, including tool use blocks.
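
Here is one possible update, assuming each helper takes the messages list plus the new message. The signatures and the to_content helper are assumptions, and a SimpleNamespace object stands in for an API response in the usage example.

```python
from types import SimpleNamespace


# Hypothetical helper: unwraps a response object, or passes strings
# and lists of blocks through unchanged (neither has a content attribute)
def to_content(message):
    return message.content if hasattr(message, "content") else message


# Assumed signature: (messages, message)
def add_user_message(messages, message):
    messages.append({"role": "user", "content": to_content(message)})


# Assumed signature: (messages, message)
def add_assistant_message(messages, message):
    messages.append({"role": "assistant", "content": to_content(message)})


# Stand-in for a multi-block API response (the ID below is made up)
response = SimpleNamespace(content=[
    SimpleNamespace(type="text", text="Let me check the time."),
    SimpleNamespace(
        type="tool_use",
        id="toolu_example",
        name="get_current_datetime",
        input={"date_format": "%H:%M:%S"},
    ),
])

messages = []
add_user_message(messages, "What is the exact time?")  # Plain string
add_assistant_message(messages, response)              # Full response object
```

Because plain strings pass through unchanged, existing calls to these helpers should keep working.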