Claude's vision capabilities let you include images in your messages and ask questions about them. You can ask Claude to describe an image's contents, compare multiple images, count objects, or work through a multi-step visual analysis.

Image Handling Basics

A slide with an older version of the image limits and token formula listed below, beside the base64 image block code also shown below.

When working with images in Claude, keep these limits in mind:

  • Up to 100 images across all messages in a single request
  • Max size of 10MB per image, measured after base64 encoding
  • When sending one image: max height/width of 8000px
  • When sending multiple images: max height/width of 2000px
  • Images can be included as base64 encoding only
  • Each image counts as tokens based on dimensions: tokens = ⌈width / 28⌉ × ⌈height / 28⌉
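The token formula and the size limit above are easy to check before you send a request. This is a minimal sketch: the function names are hypothetical, it reads 10MB conservatively as 10,000,000 bytes (an assumption), and it applies the formula to the dimensions as given, ignoring any resizing that may happen on the API side.

```python
import math

PATCH_SIZE = 28  # divisor from the token formula
MAX_ENCODED_BYTES = 10_000_000  # assumption: 10MB read as decimal megabytes


def estimate_image_tokens(width: int, height: int) -> int:
    """Hypothetical helper: ceil(width / 28) * ceil(height / 28)."""
    return math.ceil(width / PATCH_SIZE) * math.ceil(height / PATCH_SIZE)


def base64_size(raw_bytes: int) -> int:
    """Hypothetical helper: padded base64 turns every 3 bytes into 4 characters."""
    return 4 * math.ceil(raw_bytes / 3)


def fits_size_limit(raw_bytes: int) -> bool:
    """Hypothetical helper: the limit applies to the encoded size, not the file size."""
    return base64_size(raw_bytes) <= MAX_ENCODED_BYTES


print(estimate_image_tokens(1000, 1000))  # 36 * 36 = 1296
print(fits_size_limit(8_000_000))  # False: encodes to 10,666,668 bytes
```

Because base64 adds about a third to the size, a file that looks comfortably under 10MB on disk can still exceed the limit once encoded.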

To include an image, you add an image block to your user message alongside text blocks. Here's the structure:

python
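import base64

# Assumed minimal version of the helper: appends one user turn to the conversation
def add_user_message(messages, content):
    messages.append({"role": "user", "content": content})

messages = []

# Read the file as raw bytes, then convert them to a base64 string
with open("image.png", "rb") as f:
    image_bytes = base64.standard_b64encode(
        f.read()
    ).decode("utf-8")

add_user_message(messages, [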
    # Image Block
    {
        "type": "image",
        "source": {
            "type": "base64",
            "media_type": "image/png",
            "data": image_bytes,
        }
    },
    # Text Block
    {
        "type": "text",
        "text": "What do you see in this image?"
    }
])
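The example above hard-codes "image/png", but media_type has to match the actual format of the image. One way to handle several formats is sketched here, assuming the file extension reflects the real format; the image_block helper and the MEDIA_TYPES table are hypothetical names.

```python
import base64
from pathlib import Path

# Hypothetical lookup table; assumes the extension matches the file's real format
MEDIA_TYPES = {
    ".png": "image/png",
    ".jpg": "image/jpeg",
    ".jpeg": "image/jpeg",
    ".gif": "image/gif",
    ".webp": "image/webp",
}


def image_block(filename: str, data: bytes) -> dict:
    """Hypothetical helper: build a base64 image block from raw file bytes."""
    suffix = Path(filename).suffix.lower()
    if suffix not in MEDIA_TYPES:
        raise ValueError(f"Unrecognized image extension: {suffix!r}")
    return {
        "type": "image",
        "source": {
            "type": "base64",
            "media_type": MEDIA_TYPES[suffix],
            "data": base64.standard_b64encode(data).decode("utf-8"),
        },
    }
```

With a file on disk, you would call it as image_block("photo.jpg", Path("photo.jpg").read_bytes()) and place the result in the content list next to your text block.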

Message Flow

User message with an image block of raw image data and a text block to Claude, whose reply begins "I see a tall tree".

The conversation works just like a text-only interaction. Your server sends Claude a user message containing both image and text blocks, and Claude responds with a text message analyzing the image.
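One round trip might look like the sketch below. It assumes client is an Anthropic Python SDK client and model is the name of a vision-capable model you supply; the ask_about_image function and the max_tokens value of 1024 are illustrative choices.

```python
import base64


def ask_about_image(client, model: str, png_bytes: bytes, question: str) -> str:
    """Hypothetical helper: send one PNG plus a question and return the reply text."""
    image_data = base64.standard_b64encode(png_bytes).decode("utf-8")
    response = client.messages.create(
        model=model,
        max_tokens=1024,  # assumption: enough room for a short description
        messages=[{
            "role": "user",
            "content": [
                {
                    "type": "image",
                    "source": {
                        "type": "base64",
                        "media_type": "image/png",
                        "data": image_data,
                    },
                },
                {"type": "text", "text": question},
            ],
        }],
    )
    # The reply is a list of content blocks; join only the text ones
    return "".join(block.text for block in response.content if block.type == "text")
```

Passing the client in as an argument keeps the function easy to test with a stand-in object.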

Prompting Techniques

User message with a photo of 12 marbles and the counting question, then Claude's reply of 13 marbles marked with a red X.

Good prompting technique is the most important factor in getting useful results from Claude's vision capabilities. Simple prompts often produce poor results, even with clear images.

For example, asking "How many marbles are in this image?" about an image of 12 marbles might return an incorrect count of 13. You can substantially improve accuracy by applying the same prompt engineering techniques you'd use for text:

  • Providing detailed guidelines and analysis steps
  • Using one-shot or multi-shot examples
  • Breaking down complex tasks into smaller steps

Step-by-Step Analysis

A marble photo and the step-by-step counting prompt go to Claude, whose reply "I count 12 marbles in this image" is correct.

Instead of a simple question, provide Claude with a methodology:

Analyze this image of marbles and determine the exact count using this methodology:
1. Begin by identifying each unique marble one at a time. Assign each a number as you identify it.
2. Verify your result by counting with a different method. Start from the bottom-left corner and work row by row, from left to right.

What is the exact, verified number of marbles in this image?

This structured approach helps Claude get the correct count of 12 marbles.
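A step-by-step reply contains many numbers besides the answer, so your code needs a dependable way to find the final count. This sketch appends one extra instruction to the prompt above, asking for a closing "Count: N" line; that instruction and both helper names are assumptions added for illustration.

```python
import re
from typing import Optional

COUNTING_PROMPT = (
    "Analyze this image of marbles and determine the exact count using this methodology:\n"
    "1. Begin by identifying each unique marble one at a time. "
    "Assign each a number as you identify it.\n"
    "2. Verify your result by counting with a different method. "
    "Start from the bottom-left corner and work row by row, from left to right.\n\n"
    "What is the exact, verified number of marbles in this image?\n"
    # Assumption: extra formatting instruction, not part of the original prompt
    "End your reply with a line of the form 'Count: N'."
)


def counting_message(png_base64: str) -> dict:
    """Hypothetical helper: pair a base64-encoded PNG with the counting prompt."""
    source = {"type": "base64", "media_type": "image/png", "data": png_base64}
    return {
        "role": "user",
        "content": [
            {"type": "image", "source": source},
            {"type": "text", "text": COUNTING_PROMPT},
        ],
    }


def parse_count(reply: str) -> Optional[int]:
    """Hypothetical helper: return the last 'Count: N' value, or None if absent."""
    matches = re.findall(r"Count:\s*(\d+)", reply)
    return int(matches[-1]) if matches else None
```

Returning None when the line is missing lets the caller retry instead of mistaking an intermediate number for the answer.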

One-Shot Examples

An example photo labeled as 11 marbles, then a target photo; Claude correctly replies "I count 12 marbles in this image".

You can also use one-shot prompting by including multiple image-text pairs in a single message:

[Image of 11 marbles]
The image above has 11 marbles in it.

[Image of 12 marbles]  
How many marbles are in this image?

Providing a correctly labeled example can significantly improve Claude's accuracy on the target image.
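In code, this pattern is a single user message whose content alternates image and text blocks, with the target image and question last. A minimal sketch, assuming every image is a PNG that is already base64-encoded; both function names are hypothetical.

```python
def png_block(png_base64: str) -> dict:
    """Hypothetical helper: wrap an already-encoded PNG (assumed format) in an image block."""
    return {
        "type": "image",
        "source": {"type": "base64", "media_type": "image/png", "data": png_base64},
    }


def counting_message_with_examples(examples: list, target_base64: str) -> dict:
    """Hypothetical helper: examples is a list of (png_base64, known_count) pairs."""
    content = []
    for example_base64, count in examples:
        # Each example image is followed by text stating its known answer
        content.append(png_block(example_base64))
        content.append({"type": "text", "text": f"The image above has {count} marbles in it."})
    # The target image and the real question come last
    content.append(png_block(target_base64))
    content.append({"type": "text", "text": "How many marbles are in this image?"})
    return {"role": "user", "content": content}
```

Passing one pair gives a one-shot prompt; passing several gives a multi-shot prompt, at the cost of extra tokens for each example image.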

Real-World Example: Fire Risk Assessment

Annotated satellite photo of a house surrounded by dense trees, with arrows marking the three risk features listed below.

Here's a practical application: automating fire risk assessments for home insurance. Insurance companies often require homeowners to trim trees around their property to reduce wildfire risk. Instead of sending inspectors to each property, you can use satellite imagery with Claude.

The system analyzes satellite images to identify:

  • Dense, close-packed trees near the residence
  • Difficult access routes for emergency services
  • Branches overhanging the residence

Rather than a simple prompt like "provide a fire risk score," give Claude a detailed analysis framework:

Analyze the attached satellite image of a property with these specific steps:

1. Residence identification: Locate the primary residence on the property by looking for:
   - The largest roofed structure
   - Typical residential features (driveway connection, regular geometry)
   - Distinction from other structures (garages, sheds, pools)

2. Tree overhang analysis: Examine all trees near the primary residence:
   - Identify any trees whose canopy extends directly over any portion of the roof
   - Estimate the percentage of roof covered by overhanging branches (0-25%, 25-50%, 50-75%, 75%+)
   - Note particularly dense areas of overhang

3. Fire risk assessment: For any overhanging trees, evaluate:
   - Potential wildfire vulnerability (ember catch points, continuous fuel paths to structure)
   - Proximity to chimneys, vents, or other roof openings if visible
   - Areas where branches create a "bridge" between wildland vegetation and the structure

4. Defensible space identification: Assess the property's overall vegetative structure:
   - Identify if trees connect to form a continuous canopy over or near the home
   - Note any obvious fuel ladders (vegetation that can carry fire from ground to tree to roof)

5. Fire risk rating: Based on your analysis, assign a Fire Risk Rating from 1-4:
   - Rating 1 (Low Risk): No tree branches overhanging the roof, good defensible space around
   - Rating 2 (Moderate Risk): Minimal overhang (<25% of roof), some separation between tree canopies
   - Rating 3 (High Risk): Significant overhang (25-50% of roof), connected tree canopies, multiple points of vulnerability
   - Rating 4 (Severe Risk): Extensive overhang (>50% of roof), dense vegetation against structure

For each item above (1-5), write one sentence summarizing your findings, with your final response being the numerical rating.

This prompt guides Claude through a systematic analysis that ends in an actionable rating. When tested on a heavily tree-covered property, Claude correctly rated it "3 (High Risk)" because of significant tree overhang and connected canopies around the structure.
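To automate the assessment, you also need to turn Claude's reply into a value your system can store. The sketch below assumes Claude follows the prompt's last instruction and puts the rating on the final line; parse_fire_risk is a hypothetical helper, and the sample reply is invented for illustration.

```python
import re

# Labels taken from the rating scale in the prompt
RISK_LABELS = {1: "Low Risk", 2: "Moderate Risk", 3: "High Risk", 4: "Severe Risk"}


def parse_fire_risk(reply: str) -> tuple:
    """Hypothetical helper: return (rating, label) from the reply's final line."""
    lines = [line for line in reply.splitlines() if line.strip()]
    # Assumption: the rating is the last standalone digit 1-4 on the last non-empty line
    matches = re.findall(r"\b([1-4])\b", lines[-1]) if lines else []
    if not matches:
        raise ValueError("No rating from 1-4 found on the final line")
    rating = int(matches[-1])
    return rating, RISK_LABELS[rating]


# Invented sample text, not real model output
sample_reply = "1. The residence is the large central roof.\n\n3 (High Risk)"
print(parse_fire_risk(sample_reply))  # (3, 'High Risk')
```

Looking only at the final line avoids confusing the rating with the step numbers earlier in the reply, and raising an error gives you a natural point to route unclear cases to a human reviewer.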

The key takeaway: Claude's vision capabilities are powerful, but they require the same careful prompt engineering you'd use for any complex task. Invest time in detailed, structured prompts rather than relying on simple questions.