Implementing a client

Lesson 547 min

Now that we have our MCP server working, it's time to build the client side. The client is what allows our application to communicate with the MCP server and access its functionality.

Understanding the Client Architecture

Before diving into the code, let's clarify an important point about MCP projects. Normally, you'd implement either an MCP client or an MCP server, not both. We're building both in this project only so you can see how they work together.

Diagram of our server containing the MCP client, which connects both ways to a separate MCP server.

The client side, which lives in mcp_client.py, consists of two main components:

  • MCP Client - A custom class we create to make the session easier to use
  • Client Session - The actual connection to the server (part of the MCP Python SDK)

Diagram of mcp_client.py containing the MCP Client and the Client Session, which connects to a separate MCP server.

The client session holds resources that must be cleaned up when we're done with it, which is why we wrap it in our custom class. The wrapper opens the connection and cleans it up automatically, so the rest of our code doesn't have to.
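
Here is a minimal sketch of what such a wrapper could look like, assuming it is written as an async context manager built on the standard library's AsyncExitStack. The open_fake_session helper, the events list, and the private attribute names are hypothetical stand-ins so the example runs without a server; the project's real class may be organized differently.

```python
import asyncio
from contextlib import AsyncExitStack, asynccontextmanager

events = []  # Hypothetical log that makes the lifecycle order visible


@asynccontextmanager
async def open_fake_session(command, args):
    """Hypothetical stand-in for the SDK's transport and session setup."""
    events.append("open")
    try:
        yield {"command": command, "args": args}  # Placeholder session object
    finally:
        events.append("close")


class MCPClient:
    """Sketch of the wrapper; the internals here are assumptions."""

    def __init__(self, command: str, args: list[str]):
        self._command = command
        self._args = args
        self._session = None
        self._stack = AsyncExitStack()

    async def __aenter__(self):
        # The stack remembers every resource it opens
        self._session = await self._stack.enter_async_context(
            open_fake_session(self._command, self._args)
        )
        return self

    async def __aexit__(self, exc_type, exc, tb):
        # Runs on normal exit and on errors, closing resources in reverse order
        await self._stack.aclose()
        self._session = None

    def session(self):
        # Fail early if the client is used outside its async with block
        if self._session is None:
            raise ConnectionError("Client is not connected")
        return self._session


async def main():
    async with MCPClient("uv", ["run", "mcp_server.py"]) as client:
        client.session()
        events.append("use")


asyncio.run(main())
print(events)  # ['open', 'use', 'close']
```

An exit stack is convenient here because a real connection usually involves more than one resource (a transport and a session on top of it), and the stack closes all of them even if our code raises an exception.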

How the Client Fits Into Our Application

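Remember our application flow? To let Claude use tools, our CLI code needs the MCP server at two key points: to list the available tools so it can send them to Claude, and to call a tool when Claude requests one.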

Sequence diagram of the application flow, highlighting where our CLI code uses the client to list tools and to call a tool.

The client enables both of these interactions by exposing the server's functionality to our codebase.

Implementing Core Client Functions

We need to implement two essential functions: list_tools and call_tool.

List Tools Function

This function gets all available tools from the server:

python
from mcp import types

async def list_tools(self) -> list[types.Tool]:
    # Method of MCPClient: ask the server for its tools and unwrap the list
    result = await self.session().list_tools()
    return result.tools

It's straightforward: we access our session (the connection to the MCP server), call its built-in list_tools method, and return the tools from the result.
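
Before these tools can go to Claude, they need to be reshaped into the format Claude's API expects. Here is a minimal sketch, assuming each MCP tool exposes name, description, and inputSchema, and that Claude's tool definitions use name, description, and input_schema. The Tool dataclass is a simplified stand-in for types.Tool, while to_claude_tools is hypothetical.

```python
from dataclasses import dataclass
from typing import Optional


@dataclass
class Tool:
    """Simplified stand-in for mcp.types.Tool (assumed fields only)."""
    name: str
    description: Optional[str]
    inputSchema: dict


def to_claude_tools(tools: list[Tool]) -> list[dict]:
    """Hypothetical helper: map MCP tools to Claude tool definitions."""
    definitions = []
    for tool in tools:
        # The JSON Schema is passed through unchanged under a new key
        definition = {"name": tool.name, "input_schema": tool.inputSchema}
        # Leave the description out when the server did not provide one
        if tool.description:
            definition["description"] = tool.description
        definitions.append(definition)
    return definitions


# The description and doc_id parameter match the server's read_doc_contents tool
sample = Tool(
    name="read_doc_contents",
    description="Read the contents of a document and return it as a string.",
    inputSchema={
        "type": "object",
        "properties": {"doc_id": {"type": "string"}},
        "required": ["doc_id"],
    },
)
claude_tools = to_claude_tools([sample])
print(claude_tools[0]["name"])  # read_doc_contents
```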

Call Tool Function

This function executes a specific tool on the server:

python
from mcp import types

async def call_tool(
    self, tool_name: str, tool_input: dict
) -> types.CallToolResult | None:
    # Method of MCPClient: forward the name and arguments to the server
    return await self.session().call_tool(tool_name, tool_input)

We pass the tool name and input parameters (both provided by Claude) to the server and return its result.
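
That result eventually has to travel back to Claude. The sketch here shows one way to package it, assuming the result carries a content list and an isError flag, and that Claude accepts a tool_result block with tool_use_id, content, and is_error. The dataclasses are simplified stand-ins for the SDK types, and to_tool_result, the ID, and the sample text are hypothetical.

```python
from dataclasses import dataclass
from typing import Optional


@dataclass
class TextContent:
    """Simplified stand-in for mcp.types.TextContent."""
    text: str
    type: str = "text"


@dataclass
class CallToolResult:
    """Simplified stand-in for mcp.types.CallToolResult."""
    content: list
    isError: bool = False


def to_tool_result(tool_use_id: str, result: Optional[CallToolResult]) -> dict:
    """Hypothetical helper: wrap a tool's output in a tool_result block."""
    if result is None:
        # call_tool is annotated as possibly returning None, so report an error
        text, is_error = "The tool returned no result", True
    else:
        # Keep only text items; other content types are ignored in this sketch
        text = "\n".join(c.text for c in result.content if c.type == "text")
        is_error = result.isError
    return {
        "type": "tool_result",
        "tool_use_id": tool_use_id,  # Links the result to Claude's request
        "content": text,
        "is_error": is_error,
    }


# The ID and text are made-up values for illustration
block = to_tool_result("call_1", CallToolResult([TextContent("Sample text")]))
print(block["content"])  # Sample text
```

Passing the error flag along lets Claude see that a tool call failed and react to it, rather than having our application stop.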

Testing the Client

To verify our implementation works, we can test it directly. The client file includes a testing harness that connects to the MCP server and runs commands against it. Have it call list_tools() and print the result:

python
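import asyncio

async def main():  # Illustrative wrapper: async with needs an async function
    # Start the server with "uv run mcp_server.py" and connect to it
    async with MCPClient(command="uv", args=["run", "mcp_server.py"]) as client:
        result = await client.list_tools()
        print(result)

if __name__ == "__main__":
    asyncio.run(main())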

Running uv run mcp_client.py should print a list of available tools with their descriptions and input schemas. You should see the tools we defined in our server, such as read_doc_contents and edit_document.
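
If you'd rather not scan the printed output by eye, a small check can compare the tool names against the ones we expect. This is a minimal sketch, assuming each tool has a name attribute; missing_tools and StubClient are hypothetical, and the stub deliberately leaves out one tool so the check has something to report.

```python
import asyncio
from types import SimpleNamespace

# The two tool names we expect the server to expose
EXPECTED = {"read_doc_contents", "edit_document"}


async def missing_tools(client) -> set[str]:
    """Hypothetical helper: return expected names the server did not list."""
    tools = await client.list_tools()
    return EXPECTED - {tool.name for tool in tools}


class StubClient:
    """Hypothetical stand-in for MCPClient that lists only one tool."""

    async def list_tools(self):
        return [SimpleNamespace(name="read_doc_contents")]


missing = asyncio.run(missing_tools(StubClient()))
print(missing)  # {'edit_document'}
```

Against the real client, you would await missing_tools(client) inside the async with block and expect an empty set.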

End-to-End Testing

Now that both the client and server are working, we can test the complete flow. Running our main application and asking Claude "What are the contents of the report.pdf document?" should trigger this sequence:

  1. Our application sends the list of available tools to Claude
  2. Claude decides to use the read_doc_contents tool
  3. Our client calls the tool on the server
  4. The server returns the document contents
  5. Claude responds with the information
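
These five steps can be sketched as a single loop. To keep it runnable offline, FakeClient and fake_claude are hypothetical stand-ins for the MCP client and the Claude API call, and the ID and the document text are made up. The sketch also assumes one content block per reply, whereas a real reply can contain several.

```python
import asyncio


class FakeClient:
    """Hypothetical stand-in for MCPClient plus the server behind it."""

    docs = {"report.pdf": "Sample report text."}  # Made-up contents

    async def list_tools(self):
        return [{"name": "read_doc_contents"}]

    async def call_tool(self, tool_name, tool_input):
        # Returns plain text for brevity
        return self.docs[tool_input["doc_id"]]


def fake_claude(messages, tools):
    """Hypothetical stand-in for Claude with scripted replies."""
    last = messages[-1]["content"]
    if isinstance(last, str):
        # A plain question: request the first available tool
        return {
            "type": "tool_use",
            "id": "call_1",
            "name": tools[0]["name"],
            "input": {"doc_id": "report.pdf"},
        }
    # A tool result: answer using its content
    return {"type": "text", "text": f"The document says: {last[0]['content']}"}


async def ask(client, question):
    tools = await client.list_tools()
    messages = [{"role": "user", "content": question}]
    while True:
        # Steps 1 and 2: send the tools and see what Claude decides
        block = fake_claude(messages, tools)
        if block["type"] != "tool_use":
            return block["text"]  # Step 5: the final answer
        messages.append({"role": "assistant", "content": [block]})
        # Steps 3 and 4: call the tool and collect the server's output
        output = await client.call_tool(block["name"], block["input"])
        result = {
            "type": "tool_result",
            "tool_use_id": block["id"],
            "content": output,
        }
        messages.append({"role": "user", "content": [result]})


answer = asyncio.run(ask(FakeClient(), "Show me report.pdf"))
print(answer)  # The document says: Sample report text.
```

Looping until Claude stops requesting tools means the same code handles questions that need several tool calls in a row.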

The client acts as the bridge between our application code and the MCP server, letting us use the server's functionality without handling low-level connection details.