Implementing the RAG flow

Lesson 38 · 15 min

Now that we understand the RAG (retrieval-augmented generation) flow conceptually, let's implement it with a practical example. We'll work through all five steps, from chunking the source text to finding the chunks most relevant to a user's query.

Setting Up the Vector Database

For this implementation, we'll use a custom VectorIndex class that provides the basic functionality we need for storing and searching embeddings. The class handles vector storage, distance calculations (cosine distance, which is derived from cosine similarity), and document retrieval.
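
The class source isn't shown in this lesson, so here is a minimal sketch of how such an index could work. Only the names add_vector and search and the (document, distance) result shape come from the lesson. The internals are assumptions: an in-memory list, a brute-force scan, and distance defined as 1 minus cosine similarity.

```python
import math


class VectorIndex:
    """Hypothetical stand-in for the lesson's VectorIndex; internals are assumed."""

    def __init__(self):
        self._entries = []  # list of (vector, document) pairs

    def add_vector(self, vector, document):
        self._entries.append((list(vector), document))

    def search(self, query, k):
        # Brute force: score every stored vector, then keep the k closest.
        scored = [
            (doc, self._cosine_distance(query, vec)) for vec, doc in self._entries
        ]
        scored.sort(key=lambda pair: pair[1])
        return scored[:k]

    @staticmethod
    def _cosine_distance(a, b):
        if len(a) != len(b):
            raise ValueError("vectors must have the same dimension")
        norm = math.hypot(*a) * math.hypot(*b)
        if norm == 0:
            return 1.0  # assumption: treat a zero vector as unrelated to everything
        dot = sum(x * y for x, y in zip(a, b))
        return 1.0 - dot / norm


# Made-up 2D vectors, just to exercise the class.
demo = VectorIndex()
demo.add_vector([1.0, 0.0], {"content": "east"})
demo.add_vector([0.0, 1.0], {"content": "north"})
demo.add_vector([1.0, 1.0], {"content": "northeast"})

hits = demo.search([1.0, 0.1], 2)
print([doc["content"] for doc, _ in hits])  # ['east', 'northeast']
```

A full scan like this is fine for a single report, since every query only has to be compared against a handful of chunks.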

The Five-Step RAG Implementation

Let's walk through each step of the RAG process:

Step 1: Chunk the Text by Section

First, we need to break our source document into manageable chunks. We'll use the same section-based chunking approach from earlier:

```python
# text holds the contents of report.md
chunks = chunk_by_section(text)
```

This splits our report.md file into logical sections that we can process individually.
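
As a reminder of what section-based chunking involves, here is the helper from the earlier lesson. It splits on Markdown "## " headings, and the sample text is made up.

```python
import re


def chunk_by_section(document_text):
    # Each section starts with a level-2 heading ("## ").
    # The split removes the "## " marker, but the heading text stays with its section.
    pattern = r"\n## "
    return re.split(pattern, document_text)


# Hypothetical sample standing in for report.md.
sample = (
    "# Report\nIntro text.\n\n"
    "## Methodology\nHow the work was done.\n\n"
    "## Findings\nWhat was learned.\n"
)

sample_chunks = chunk_by_section(sample)
print([chunk.splitlines()[0] for chunk in sample_chunks])
# ['# Report', 'Methodology', 'Findings']
```

Keeping the heading text inside its chunk means the section title also contributes to that chunk's embedding.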

Step 2: Generate Embeddings for Each Chunk

Next, we convert each text chunk into a numerical embedding that captures its semantic meaning:

```python
# One embedding per chunk, in the same order as chunks
embeddings = generate_embedding(chunks)
```

Because each embedding is a vector of numbers, we can measure how similar two pieces of text are by comparing their vectors.
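
To make "text in, comparable vectors out" concrete without calling a model, the sketch below swaps in simple word counts over a tiny vocabulary. The name toy_embedding, the vocabulary, and the sample strings are all hypothetical. Word counts do not capture semantic meaning the way a real embedding model does; they only mimic the input and output shapes, assuming the function accepts either one string or a list.

```python
import re

# Hypothetical fixed vocabulary: one vector dimension per word.
VOCAB = ["software", "engineering", "budget", "report"]


def toy_embedding(value):
    """Word-count stand-in for a real embedding model (not semantic)."""
    if isinstance(value, str):
        words = re.findall(r"[a-z]+", value.lower())
        return [words.count(term) for term in VOCAB]
    # A list of strings yields a list of vectors in the same order.
    return [toy_embedding(text) for text in value]


def dot(a, b):
    return sum(x * y for x, y in zip(a, b))


vectors = toy_embedding(["Software engineering report", "Budget report"])
print(vectors)  # [[1, 1, 0, 1], [0, 0, 1, 1]]

# A larger dot product means more vocabulary words in common.
probe = toy_embedding("software report")
print([dot(probe, vec) for vec in vectors])  # [2, 1]
```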

Step 3: Store Embeddings in the Vector Database

Now we create our vector store and populate it with our embeddings and their associated text:

```python
store = VectorIndex()

# Pair each embedding with the chunk it was generated from
for embedding, chunk in zip(embeddings, chunks):
    store.add_vector(embedding, {"content": chunk})
```

Notice that we store both the embedding and the original text. This is crucial: when we retrieve similar embeddings later, the numerical vectors alone aren't useful to us as developers, so we need the human-readable content they represent.

Step 4: Generate an Embedding for the User Query

When a user asks a question, we need to convert their query into the same embedding space as our stored documents:

```python
user_embedding = generate_embedding("What did the software engineering dept do last year?")
```
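
A small sketch can show why the query has to land in the same space as the documents. It assumes a toy word-count embedding in place of a real model, and two hypothetical vocabularies stand in for two different models: both produce 2D vectors, but the dimensions mean different things.

```python
# Hypothetical "models": same dimension count, different meaning per dimension.
VOCAB_A = ["software", "finance"]
VOCAB_B = ["finance", "software"]


def embed(text, vocab):
    # Toy embedding: count how often each vocabulary word appears.
    words = text.lower().split()
    return [words.count(term) for term in vocab]


docs = ["software team update", "finance team update"]
stored = [embed(doc, VOCAB_A) for doc in docs]  # documents use space A


def best_match(query_vector):
    # Return the document whose vector has the largest dot product with the query.
    scores = [sum(q * s for q, s in zip(query_vector, vec)) for vec in stored]
    return docs[scores.index(max(scores))]


same_space = best_match(embed("software news", VOCAB_A))
other_space = best_match(embed("software news", VOCAB_B))
print(same_space)   # software team update
print(other_space)  # finance team update
```

The mismatched query raises no error; it simply retrieves the wrong document.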

Step 5: Search for Relevant Documents

Finally, we search our vector store to find the most relevant chunks:

python
results = store.search(user_embedding, 2)

for doc, distance in results:
    print(distance, "\n", doc["content"][0:200], "\n")

This returns the two most similar chunks along with their cosine distance scores.

[Figure: The user query vector (0.1, 0.89) goes to the vector database, which returns the "closest" stored vector, (0.295, 0.955).]

The diagram above illustrates how the vector database processes a user query. The question is converted to an embedding vector, and the database finds the stored vectors that are "closest" to it. The diagram uses two dimensions for readability; real embeddings have many more, but the comparison works the same way.
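
We can put numbers on "closest" with the diagram's two vectors. This sketch assumes distance is 1 minus cosine similarity, and it adds a hypothetical second stored vector, (0.95, 0.3), so there is something to compare against.

```python
import math


def cosine_distance(a, b):
    # Assumption: distance = 1 - cosine similarity; vectors are non-zero.
    dot = sum(x * y for x, y in zip(a, b))
    return 1.0 - dot / (math.hypot(*a) * math.hypot(*b))


query = (0.1, 0.89)        # from the diagram
candidates = [
    (0.295, 0.955),        # from the diagram
    (0.95, 0.3),           # hypothetical, added for contrast
]

for vec in candidates:
    print(vec, round(cosine_distance(query, vec), 3))
# (0.295, 0.955) 0.018
# (0.95, 0.3) 0.594

closest = min(candidates, key=lambda vec: cosine_distance(query, vec))
```

The diagram's vector points in almost the same direction as the query, so its distance is near zero.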

Understanding the Results

When we run this example with the query about the software engineering department, we get back two relevant sections:

  • Section 2: Software Engineering - Project Phoenix Stability Enhancements (distance: 0.71)
  • Methodology section (distance: 0.72)

The lower the distance, the more similar the content is to our query, so the Software Engineering section ranks slightly ahead of Methodology. Both results are relevant to our question about what the software engineering department accomplished.
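
To see why lower is better, we can convert the scores back to similarities. This assumes the index uses the common definition of cosine distance, 1 minus cosine similarity; the symbols q (query embedding) and v (chunk embedding) are introduced here for illustration.

$$
d(q, v) = 1 - \frac{q \cdot v}{\lVert q \rVert \, \lVert v \rVert}
$$

$$
d = 0.71 \;\Rightarrow\; \text{similarity} = 1 - 0.71 = 0.29, \qquad
d = 0.72 \;\Rightarrow\; \text{similarity} = 1 - 0.72 = 0.28
$$

Under that definition, the distance ranges from 0 (same direction) through 1 (orthogonal) to 2 (opposite direction).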

Why Store Content with Embeddings

You might wonder why we store the original text alongside each embedding. The reason is practical: an embedding is just an array of numbers with no direct meaning to humans. When a search returns the most similar embeddings, we need the text itself, both to understand what was found and to include it in the prompt used to generate a response.
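
As a rough illustration of how the stored text gets used, here is one way search results could be turned into a prompt. The build_prompt helper, the tag names, the wording, and the sample results are all hypothetical; only the (document, distance) result shape and the "content" key come from the lesson.

```python
def build_prompt(question, results):
    """Hypothetical helper: place the retrieved text ahead of the question."""
    # Only the stored text goes into the prompt; the distances are dropped.
    context = "\n\n".join(doc["content"] for doc, _distance in results)
    return (
        "Answer the question using the context below.\n\n"
        f"<context>\n{context}\n</context>\n\n"
        f"<question>\n{question}\n</question>"
    )


# Placeholder results shaped like the output of store.search().
sample_results = [
    ({"content": "Example chunk A"}, 0.2),
    ({"content": "Example chunk B"}, 0.3),
]

prompt = build_prompt("What happened last year?", sample_results)
print(prompt)
```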

Some implementations store just an ID that points back to the original text, but for simplicity, we're storing the content directly with each vector.
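
For comparison, the ID-based approach might look like the following minimal sketch. It assumes a plain dictionary stands in for the separate document store, and the IDs, vectors, texts, and function names are all hypothetical.

```python
import math

# Hypothetical document store; in practice this could be a database or files.
documents = {
    "chunk-0": "Text about software engineering",
    "chunk-1": "Text about finance",
}

# The index keeps only (vector, id) pairs, with no text.
index = [
    ([1.0, 0.0], "chunk-0"),
    ([0.0, 1.0], "chunk-1"),
]


def cosine_distance(a, b):
    # Assumption: distance = 1 - cosine similarity; vectors are non-zero.
    dot = sum(x * y for x, y in zip(a, b))
    return 1.0 - dot / (math.hypot(*a) * math.hypot(*b))


def search_ids(query, k):
    # Rank entries by distance and return only their IDs.
    ranked = sorted(index, key=lambda entry: cosine_distance(query, entry[0]))
    return [doc_id for _, doc_id in ranked[:k]]


# A second lookup turns each ID back into readable text.
ids = search_ids([0.9, 0.1], 1)
texts = [documents[doc_id] for doc_id in ids]
print(texts)  # ['Text about software engineering']
```

This keeps the index smaller, at the cost of an extra lookup and of keeping the two stores in sync.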

What's Next

This implementation covers the core RAG workflow, from chunking through retrieval, but there is still room to improve it. In real-world applications, this basic approach won't always return the results you expect, and we'll explore refinements for those cases in upcoming sections.