Model Context Protocol (MCP) is a communication layer that provides Claude with context and tools without requiring you to write tedious integration code. Instead of building every tool function yourself, you connect to specialized servers that define and run those tools for you.

[Figure: Our server's MCP Client connects to two MCP Servers that each hold tools, prompts, and resources and call an outside service.]

The basic architecture has two parts: an MCP Client (your server) connects to MCP Servers that contain tools, prompts, and resources. Each MCP Server acts as an interface to an outside service such as GitHub, AWS, or a database.
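To make the client-server link concrete, here is a minimal sketch of how a client might ask a server what it offers. MCP messages use JSON-RPC 2.0, with one listing method each for tools, prompts, and resources. The `make_request` helper is hypothetical, and the sketch leaves out the transport and the `_meta` field, with the protocol version and client capabilities, that every real MCP request carries.

```python
import json
from itertools import count

# One listing method per kind of capability an MCP Server can hold.
DISCOVERY_METHODS = {
    "tools": "tools/list",
    "prompts": "prompts/list",
    "resources": "resources/list",
}

# Each request needs a unique id so the reply can be matched to it.
_ids = count(1)


def make_request(method, params=None):
    """Hypothetical helper: serialize one JSON-RPC 2.0 request."""
    message = {"jsonrpc": "2.0", "id": next(_ids), "method": method}
    if params is not None:
        message["params"] = params
    return json.dumps(message)


messages = [make_request(method) for method in DISCOVERY_METHODS.values()]
for line in messages:
    print(line)
# First line: {"jsonrpc": "2.0", "id": 1, "method": "tools/list"}
```

The same three requests work against any MCP Server that supports those capabilities, whether it wraps GitHub, AWS, or a database.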

The Problem MCP Solves

Let's say you're building a chat interface where users can ask Claude about their GitHub data. A user might ask "What open pull requests are there across all my repositories?" To answer this, Claude needs tools that can access GitHub's API.

[Figure: Mockup of the sample chat app: the user question quoted above, an AI reply showing three dots, and a Send button.]

GitHub covers a lot of ground: repositories, pull requests, issues, projects, and much more. To support all of these features, you'd need to write a tool schema and a function for every operation you want Claude to perform:

[Figure: Our server holding eight GitHub tools such as get_repos and search_issues, each with its own schema and function.]

This means writing, testing, and maintaining a lot of code for functions like:

  • get_repos()
  • list_repos()
  • create_repos()
  • search_issues()
  • update_issue()
  • create_issue()
  • get_issue()
  • create_file()
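To get a feel for the work involved, here is a rough sketch of just one of these tools, search_issues(), written by hand: a schema that describes it to Claude and a function that calls GitHub's search endpoint. The `query` and `token` parameters, the `build_search_request` helper, and the `example` user are assumptions for illustration, and pagination, rate limits, and error handling are left out.

```python
import json
import urllib.parse
import urllib.request

# Part 1: the schema Claude reads. The "query" parameter is an assumed name.
SEARCH_ISSUES_SCHEMA = {
    "name": "search_issues",
    "description": "Search GitHub issues and pull requests.",
    "input_schema": {
        "type": "object",
        "properties": {
            "query": {"type": "string", "description": "GitHub search query"},
        },
        "required": ["query"],
    },
}


def build_search_request(query, token):
    """Hypothetical helper: build the HTTP request without sending it."""
    url = "https://api.github.com/search/issues?" + urllib.parse.urlencode({"q": query})
    headers = {
        "Accept": "application/vnd.github+json",
        "Authorization": f"Bearer {token}",
    }
    return urllib.request.Request(url, headers=headers)


# Part 2: the function your server runs when Claude asks for this tool.
def search_issues(query, token):
    """Send the search and keep only the title and URL of each match."""
    with urllib.request.urlopen(build_search_request(query, token), timeout=10) as response:
        items = json.load(response)["items"]
    return [{"title": item["title"], "url": item["html_url"]} for item in items]


# Placeholder user and token; this only builds the request, so no network is used.
request = build_search_request("is:pr is:open user:example", "placeholder-token")
print(request.full_url)
# https://api.github.com/search/issues?q=is%3Apr+is%3Aopen+user%3Aexample
```

Every other function in the list needs its own schema and function pair, and each pair has to be kept in step with GitHub's API.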

How MCP Changes This

MCP moves the work of defining and executing tools from your server to MCP Servers. Instead of writing all those GitHub tools yourself, you use an MCP Server for GitHub that someone else has built, complete with the schemas and functions you need.

[Figure: Our server holds the get_repos tool with its "schema" and "fn", and exchanges messages with an empty MCP Server and Claude.]

The MCP Server acts as a wrapper around the outside service, providing pre-built tools that you can use immediately. Your server becomes an MCP Client that connects to these specialized servers.

[Figure: Our server talks both ways with Claude and with a GitHub MCP Server whose get_repos tool (a schema and a function) calls GitHub.]
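Here is a minimal sketch of your server in the client role: it discovers get_repos and calls it without containing any GitHub code. The `Client` class, the in-process `fake_github_server` stand-in, its `user` argument, and its canned reply are all hypothetical; a real client would reach the server over a transport, typically through an MCP SDK, with the protocol version and client capabilities in each request's `_meta` field.

```python
from itertools import count


def fake_github_server(request):
    """Hypothetical stand-in for a GitHub MCP Server; returns canned data."""
    if request["method"] == "tools/list":
        schema = {"type": "object", "properties": {"user": {"type": "string"}}}
        result = {"tools": [{"name": "get_repos", "inputSchema": schema}]}
    else:  # this stand-in treats anything else as tools/call for get_repos
        user = request["params"]["arguments"]["user"]
        result = {"content": [{"type": "text", "text": f"{user}/demo-repo"}]}
    return {"jsonrpc": "2.0", "id": request["id"], "result": result}


class Client:
    """Hypothetical MCP Client with no service-specific logic."""

    def __init__(self, send):
        self._send = send  # callable that delivers a request and returns the reply
        self._ids = count(1)

    def _request(self, method, params):
        message = {"jsonrpc": "2.0", "id": next(self._ids), "method": method, "params": params}
        return self._send(message)["result"]

    def list_tools(self):
        return self._request("tools/list", {})["tools"]

    def call_tool(self, name, arguments):
        return self._request("tools/call", {"name": name, "arguments": arguments})


client = Client(fake_github_server)
names = [tool["name"] for tool in client.list_tools()]
result = client.call_tool("get_repos", {"user": "example"})
print(names)                         # ['get_repos']
print(result["content"][0]["text"])  # example/demo-repo
```

Because the client only knows how to list and call tools, pointing it at a different server gives it a different toolset with no code changes.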

Who Creates MCP Servers

Anyone can create an MCP Server. Often, service providers publish official ones themselves. For example, AWS might release its own official MCP Server with tools for its various services.

You can also create your own MCP Server to wrap access to any service you need to integrate with.
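As a rough idea of what wrapping your own service involves, this sketch exposes one tool over newline-delimited JSON-RPC messages, the framing MCP uses over standard input and output. The `get_stock` tool, the `STOCK` data, and the `handle` and `serve` functions are hypothetical. It is not a complete MCP Server, since it skips the `server/discover` request, which every server must implement, and input validation; in practice you would likely let an MCP SDK handle the protocol.

```python
import io
import json

STOCK = {"widget": 12}  # hypothetical stand-in for the service being wrapped

# Each tool pairs the definition sent to clients with the function that runs it.
TOOLS = {
    "get_stock": {
        "definition": {
            "name": "get_stock",
            "description": "Return the units in stock for an item.",
            "inputSchema": {
                "type": "object",
                "properties": {"item": {"type": "string"}},
                "required": ["item"],
            },
        },
        "fn": lambda item: str(STOCK.get(item, 0)),
    },
}


def handle(request):
    """Return the JSON-RPC reply for one request."""
    reply = {"jsonrpc": "2.0", "id": request["id"]}
    if request["method"] == "tools/list":
        reply["result"] = {"tools": [tool["definition"] for tool in TOOLS.values()]}
    elif request["method"] == "tools/call":
        params = request["params"]
        tool = TOOLS.get(params["name"])
        if tool is None:
            reply["error"] = {"code": -32602, "message": "Unknown tool"}
        else:
            text = tool["fn"](**params.get("arguments", {}))
            reply["result"] = {"content": [{"type": "text", "text": text}]}
    else:
        reply["error"] = {"code": -32601, "message": "Method not found"}
    return reply


def serve(reader, writer):
    """Read one JSON message per line and write one reply per request."""
    for line in reader:
        request = json.loads(line)
        if "id" not in request:
            continue  # notifications carry no id and get no reply
        writer.write(json.dumps(handle(request)) + "\n")
        writer.flush()


# In-memory streams stand in for sys.stdin and sys.stdout.
call = {"jsonrpc": "2.0", "id": 1, "method": "tools/call",
        "params": {"name": "get_stock", "arguments": {"item": "widget"}}}
output = io.StringIO()
serve(io.StringIO(json.dumps(call) + "\n"), output)
print(output.getvalue(), end="")
# {"jsonrpc": "2.0", "id": 1, "result": {"content": [{"type": "text", "text": "12"}]}}
```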

Common Questions

[Figure: Question and answer table on who authors MCP Servers, how they differ from calling an API directly, and how they differ from tool use.]

How is using an MCP Server different from calling a service's API directly?

MCP Servers provide tool schemas and functions already defined for you. If you call an API directly, you'll be writing those tool definitions yourself. MCP saves you that implementation work.
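What's left for you is a thin, generic translation step. This sketch turns tool definitions received from a server into the shape Claude's tool use expects; MCP names the schema field `inputSchema`, while Claude's API names it `input_schema`. The `to_claude_tool` helper and the sample definitions are hypothetical.

```python
def to_claude_tool(mcp_tool):
    """Hypothetical helper: map one MCP tool definition to Claude's tool format."""
    return {
        "name": mcp_tool["name"],
        "description": mcp_tool.get("description", ""),  # optional in MCP
        "input_schema": mcp_tool["inputSchema"],
    }


# Hypothetical definitions, as a GitHub MCP Server might return them.
server_tools = [
    {
        "name": "get_issue",
        "description": "Fetch one issue by number.",
        "inputSchema": {"type": "object", "properties": {"number": {"type": "integer"}}},
    },
    {"name": "list_repos", "inputSchema": {"type": "object", "properties": {}}},
]

claude_tools = [to_claude_tool(tool) for tool in server_tools]
print([tool["name"] for tool in claude_tools])  # ['get_issue', 'list_repos']
```

This one function covers every tool on every server, whereas calling an API directly means writing a new definition for each tool.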

Aren't MCP Servers and tool use the same thing?

No, although the two are often confused. MCP Servers and tool use are different but complementary concepts. MCP Servers provide pre-built tool schemas and functions, while tool use is the mechanism Claude uses to request a call to one of those tools and receive its result. MCP is really about who does the work of creating and maintaining the tool implementations.
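The sketch below shows where the two meet. Claude's `tool_use` block is the tool use side, the call to the server is the MCP side, and your server relays between them. The `relay` function, the `fake_call_tool` stand-in, and the sample id and arguments are assumptions, and only text results are handled.

```python
def relay(tool_use, call_tool):
    """Hypothetical glue: run a tool_use block via MCP and build the tool_result."""
    # MCP side: the server owns the implementation and executes it.
    result = call_tool(tool_use["name"], tool_use["input"])
    text = "\n".join(part["text"] for part in result["content"] if part["type"] == "text")
    # Tool use side: the reply points back to Claude's request by its id.
    return {
        "type": "tool_result",
        "tool_use_id": tool_use["id"],
        "content": text,
        "is_error": result.get("isError", False),
    }


def fake_call_tool(name, arguments):
    """Hypothetical stand-in for sending tools/call to an MCP Server."""
    return {"content": [{"type": "text", "text": f"{name} ran for {arguments['user']}"}]}


# Hypothetical block of the kind Claude emits when it wants to use a tool.
tool_use = {"type": "tool_use", "id": "toolu_example", "name": "get_repos", "input": {"user": "example"}}

tool_result = relay(tool_use, fake_call_tool)
print(tool_result["content"])  # get_repos ran for example
```

If you replaced `fake_call_tool` with a local function that returns the same shape, the tool use side would stay exactly the same; only the owner of the implementation would change.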

The key benefit is that MCP Servers give you ready-made integrations without requiring you to build and maintain that code yourself. You get the power of tool use with much less development overhead.