Introducing Retrieval Augmented Generation

Lesson 34, 2 min

Retrieval Augmented Generation (RAG) is a technique for working with large documents in Claude. Instead of cramming an entire 800-page financial report into a single prompt, RAG searches the report and includes only the sections most relevant to each question.

The Problem with Large Documents

Imagine you have a massive financial document and want to ask Claude specific questions about it, like "What risk factors does this company have?" The challenge is getting the right information from the document into the prompt so Claude can answer the question well.

[Figure: A private financial report of 800+ pages, with sections such as Executive Summary, Risk Factors, and Future Outlook.]

Option 1: Include Everything in the Prompt

The first approach seems straightforward: extract all the text from the document and put it directly into your prompt along with the user's question.

[Figure: A prompt reading "Answer the user's question about the financial document." with the whole report inside financial_document tags.]
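
Here is a minimal sketch of Option 1, assuming the report has already been extracted to plain text. The instruction line and the tag names come from this lesson's figures; the helper name build_full_document_prompt, the exact layout, and the sample text are made up for illustration.

```python
def build_full_document_prompt(document_text: str, question: str) -> str:
    """Hypothetical helper: place the entire document in a single prompt."""
    return (
        "Answer the user's question about the financial document.\n\n"
        f"<user_question>\n{question}\n</user_question>\n\n"
        f"<financial_document>\n{document_text}\n</financial_document>"
    )


# Made-up stand-in for the full text of an 800-page report.
report = (
    "Executive Summary\nRevenue grew this year.\n\n"
    "Risk Factors\nA key supplier may raise prices.\n\n"
    "Future Outlook\nWe plan to enter a new market."
)

prompt = build_full_document_prompt(report, "What risk factors does this company have?")
print(prompt)
```

Every section of the report ends up in the prompt, whether or not it has anything to do with the question.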

This approach has several problems:

  • There's a hard limit on how much text Claude can process - your document might be too long
  • Claude becomes less effective with very long prompts
  • Larger prompts cost more money and take longer to process
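
A back-of-the-envelope estimate shows how quickly the length limit can become a problem. The page size below, about 3,000 characters per page, is an assumption, not a figure from this lesson. The other two constants come from the models overview: about 2.5 characters per token (1M tokens is roughly 2.5M Unicode characters on the current tokenizer), and a 1M-token context window on the latest models. Check your model's documentation for its limit.

```python
CHARS_PER_PAGE = 3_000            # assumption: a fairly dense page of text
CHARS_PER_TOKEN = 2.5             # rough ratio on the current tokenizer, not a real tokenizer
CONTEXT_LIMIT_TOKENS = 1_000_000  # latest models; varies by model


def estimate_tokens(pages: int) -> int:
    """Hypothetical helper: approximate the token count of a document."""
    return int(pages * CHARS_PER_PAGE // CHARS_PER_TOKEN)


tokens = estimate_tokens(800)
fits = tokens <= CONTEXT_LIMIT_TOKENS
print(tokens, fits)  # 960000 True
```

With these numbers, the 800-page report fills about 96% of the context window on its own, and a slightly longer document would be too large for one prompt.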

Option 2: Break Documents into Chunks

The second approach takes more setup. You break the document into smaller chunks during a preprocessing step, then, for each user question, find and include only the relevant chunks.

[Figure: The financial report split into six chunks, such as "Auditor's Report", "Key Performance Indicators", and "Market Data".]
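
One possible way to do the preprocessing step is to split on section headings. This sketch assumes you already know the heading names and that each one sits alone on its own line; the helper chunk_by_heading and the body text are hypothetical.

```python
def chunk_by_heading(text: str, headings: set[str]) -> dict[str, str]:
    """Hypothetical helper: map each known heading to the text under it."""
    sections: dict[str, list[str]] = {}
    current = None
    for line in text.splitlines():
        stripped = line.strip()
        if stripped in headings:
            # Assumption: a line that exactly matches a heading starts a new chunk.
            current = stripped
            sections[current] = []
        elif current is not None and stripped:
            sections[current].append(stripped)
    return {heading: "\n".join(lines) for heading, lines in sections.items()}


# Made-up report text using section names from the figure.
report = """Auditor's Report
The statements are presented fairly.

Key Performance Indicators
Customer retention improved.

Market Data
Trading volume was stable."""

chunks = chunk_by_heading(
    report, {"Auditor's Report", "Key Performance Indicators", "Market Data"}
)
print(chunks["Market Data"])  # Trading volume was stable.
```

Chunking runs once per document, so its cost is not paid again for each question.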

Here's how it works at question time: when a user asks "What risks does this company face?", you search your chunks, find the "Risk Factors" chunk, and include only that section in your prompt to Claude.

[Figure: The user's question and only the relevant chunks, out of the six, go into a prompt with user_question and financial_document tags.]
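
The search step can be sketched with simple keyword overlap: score each chunk by how many words it shares with the question and keep the best one. Keyword overlap is a stand-in chosen for brevity, not a method this lesson prescribes; the stopword list, the helper names, and the chunk text are all assumptions.

```python
import re

# Assumption: a tiny, hand-picked stopword list.
STOPWORDS = {"what", "does", "this", "the", "and", "are", "by"}


def terms(text: str) -> set[str]:
    """Hypothetical helper: lowercase words, minus stopwords and a trailing 's'."""
    words = re.findall(r"[a-z]+", text.lower())
    return {word.removesuffix("s") for word in words if word not in STOPWORDS}


def best_chunk(question: str, chunks: dict[str, str]) -> str:
    """Hypothetical helper: return the heading whose chunk shares the most terms."""
    query = terms(question)
    return max(chunks, key=lambda name: len(query & terms(f"{name} {chunks[name]}")))


# Made-up chunk contents.
chunks = {
    "Auditor's Report": "The company statements are presented fairly.",
    "Risk Factors": "The company faces supply chain risks and currency risks.",
    "Market Data": "Share price and trading volume by quarter.",
}

question = "What risks does this company face?"
heading = best_chunk(question, chunks)
print(heading)  # Risk Factors

# Only the selected chunk goes into the prompt.
prompt = (
    "Answer the user's question about the financial document.\n\n"
    f"<user_question>\n{question}\n</user_question>\n\n"
    f"<financial_document>\n{heading}\n{chunks[heading]}\n</financial_document>"
)
```

Word matching like this misses synonyms: a question about "threats" would not match a chunk that only says "risks".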

Benefits of the Chunking Approach

  • Claude can focus on only the most relevant content
  • Scales up to very large documents
  • Works with multiple documents
  • Smaller prompts cost less and run faster

Challenges with Chunking

  • Requires a preprocessing step to split documents
  • Requires a search mechanism to find "relevant" chunks
  • Included chunks might not contain all the context Claude needs
  • There are many ways to chunk text, and it isn't obvious which approach is best

For example, if you include only the "Risk Factors" section, you might miss important context from the "Strategy Outlook" section, which explains how the company plans to handle those risks.
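
One common way to reduce this risk is to keep the top few chunks instead of only the best match. The sketch below assumes your search step has already assigned each chunk a relevance score; the scores and the helper name top_k are invented for illustration.

```python
import heapq


def top_k(scores: dict[str, float], k: int) -> list[str]:
    """Hypothetical helper: return the k highest-scoring chunk names, best first."""
    return heapq.nlargest(k, scores, key=scores.get)


# Made-up relevance scores for a question about company risks.
scores = {"Risk Factors": 0.91, "Strategy Outlook": 0.64, "Market Data": 0.12}

print(top_k(scores, 1))  # ['Risk Factors']
print(top_k(scores, 2))  # ['Risk Factors', 'Strategy Outlook']
```

A larger k recovers more context but also makes the prompt longer, which gives back some of the cost and speed savings.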

This is RAG

Option 2 is Retrieval Augmented Generation. RAG offers significant advantages for working with large documents, but it adds complexity: you have to decide how to split, search, and select text.

The key components of RAG are:

  • Document preprocessing and chunking
  • A search mechanism to find relevant chunks
  • A way to select which of those chunks to include in the prompt
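
These three components can be sketched as one small pipeline. Each step uses a deliberately simple stand-in that is an assumption rather than part of this lesson: splitting on blank lines, ranking by shared words, and selecting chunks under a character budget. The function names and report text are hypothetical.

```python
import re


def chunk(document: str) -> list[str]:
    """1. Preprocessing (assumption: blank lines separate chunks)."""
    return [part.strip() for part in document.split("\n\n") if part.strip()]


def words(text: str) -> set[str]:
    """Lowercase words of four or more letters, a crude way to skip filler words."""
    return set(re.findall(r"[a-z]{4,}", text.lower()))


def search(question: str, chunks: list[str]) -> list[str]:
    """2. Search: rank chunks by shared words and drop those with no match."""
    query = words(question)
    scored = [(len(query & words(c)), c) for c in chunks]
    scored.sort(key=lambda pair: pair[0], reverse=True)
    return [c for score, c in scored if score > 0]


def select(ranked: list[str], max_chars: int) -> list[str]:
    """3. Selection: in rank order, keep each chunk that still fits the budget."""
    chosen, used = [], 0
    for c in ranked:
        if used + len(c) <= max_chars:
            chosen.append(c)
            used += len(c)
    return chosen


# Made-up report text.
report = (
    "Market Data: shares traded flat.\n\n"
    "Strategy Outlook: we will add a second supplier.\n\n"
    "Risk Factors: supplier risks are rising."
)

question = "Which supplier risks matter most?"
context = select(search(question, chunk(report)), max_chars=200)  # assumed budget
print("\n".join(context))
# Risk Factors: supplier risks are rising.
# Strategy Outlook: we will add a second supplier.
```

Keeping the steps separate lets you swap in a different chunking or search strategy without rewriting the rest.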

When considering RAG for your application, weigh whether its benefits justify the added complexity for your use case. The technique shines with large document collections where you need precise, contextual answers, but it requires more upfront engineering work than simply including entire documents in prompts.