Tools allow Claude to access information from the outside world, extending its capabilities beyond what it learned during training. By default, Claude can draw only on its training data and the contents of your prompt; it can't look up current events, read real-time data, or reach external systems. Tool use addresses this limitation by giving Claude a structured way to request fresh information from your application and receive the results.

The Problem Without Tools

When users ask Claude for current information, it hits a wall. For example, if someone asks "What's the weather in San Francisco, California?" Claude has to respond with something like "I'm sorry, but I don't have access to up-to-date weather information."

This is frustrating for users: Claude could answer the question easily if it had access to the current data.

How Tool Use Works

Tool use follows a specific back-and-forth pattern between your application and Claude. Here's the complete flow:

  1. Initial Request: You send Claude a question along with a description of the tools it can use to get extra data from external sources
  2. Tool Request: Claude analyzes the question, decides it needs additional information, and replies with a request specifying exactly what data it needs
  3. Data Retrieval: Your server, not Claude, runs code to fetch the requested information from external APIs or databases
  4. Final Response: You send the retrieved data back to Claude, which then generates a complete response using both the original question and the fresh data
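
The four steps above can be sketched as a small loop. This is a minimal sketch, assuming messages shaped like those of the Anthropic Messages API (tool_use and tool_result blocks, plus a stop_reason field). The names run_tool_flow, fake_claude, and get_date are hypothetical, and fake_claude is a scripted stand-in for a real API call so the example runs offline.

```python
from typing import Any, Callable


def run_tool_flow(
    question: str,
    tools: list[dict[str, Any]],
    call_model: Callable[..., dict[str, Any]],
    handlers: dict[str, Callable[..., Any]],
    max_turns: int = 5,
) -> str:
    """Hypothetical helper: loop until the model stops asking for tools."""
    # Step 1: the conversation starts with the user's question.
    messages: list[dict[str, Any]] = [{"role": "user", "content": question}]
    for _ in range(max_turns):
        reply = call_model(messages, tools)
        messages.append({"role": "assistant", "content": reply["content"]})
        if reply["stop_reason"] != "tool_use":
            # No tool was requested, so this reply is the final response.
            return "".join(
                block["text"] for block in reply["content"] if block["type"] == "text"
            )
        results = []
        for block in reply["content"]:
            if block["type"] == "tool_use":  # Step 2: the model asked for data.
                # Step 3: our own code fetches the data.
                output = handlers[block["name"]](**block["input"])
                results.append(
                    {"type": "tool_result", "tool_use_id": block["id"], "content": str(output)}
                )
        # Step 4: the results go back to the model on the next iteration.
        messages.append({"role": "user", "content": results})
    raise RuntimeError("model kept requesting tools")


def fake_claude(messages: list[dict[str, Any]], tools: list[dict[str, Any]]) -> dict[str, Any]:
    """Assumption: a scripted stand-in for a real model call."""
    last = messages[-1]["content"]
    if isinstance(last, str):  # Plain question: request the first tool.
        request = {"type": "tool_use", "id": "call_1", "name": tools[0]["name"], "input": {}}
        return {"stop_reason": "tool_use", "content": [request]}
    # A tool result came back: use it in the answer.
    text = f"Today is {last[0]['content']}."
    return {"stop_reason": "end_turn", "content": [{"type": "text", "text": text}]}


# Hypothetical tool that takes no arguments.
date_tool = {
    "name": "get_date",
    "description": "Return today's date.",
    "input_schema": {"type": "object", "properties": {}},
}
# The handler returns a fixed placeholder date to keep the output predictable.
answer = run_tool_flow(
    "What is today's date?", [date_tool], fake_claude, {"get_date": lambda: "2030-01-15"}
)
print(answer)  # prints "Today is 2030-01-15."
```

The sketch uses a loop rather than a single round trip because Claude may need more than one tool call before it can answer. The max_turns cap keeps a confused exchange from running forever.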

Weather Example in Practice

Let's apply this flow to the weather question, where each step becomes concrete.

When a user asks about current weather, you include a description of a weather lookup tool in your request. Claude recognizes that it needs current information and asks for weather data for the specific location. Your server then calls a weather API to get real-time conditions and sends that data back to Claude. Finally, Claude combines the fresh weather data with the user's question to provide an accurate, current response.
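
To make the exchange concrete, here is a rough sketch of the data that might travel in each direction. It assumes the tool definition and message shapes of the Anthropic Messages API and leaves out other request fields such as the model name. The tool name get_weather, the fetch_weather helper, the request id, and the weather values are all hypothetical placeholders, and Claude's tool request is written by hand rather than produced by a live call.

```python
import json
from typing import Any

# Hypothetical tool definition: tells Claude how to ask for weather data.
weather_tool = {
    "name": "get_weather",
    "description": "Get the current weather for a city.",
    "input_schema": {
        "type": "object",
        "properties": {"location": {"type": "string", "description": "City and state"}},
        "required": ["location"],
    },
}


def fetch_weather(location: str) -> dict[str, Any]:
    """Hypothetical stand-in for a weather API; returns placeholder values."""
    return {"location": location, "temp_f": 62, "conditions": "foggy"}


# First request: the user's question plus the tool definition.
question = {"role": "user", "content": "What's the weather in San Francisco, California?"}
first_request = {"tools": [weather_tool], "messages": [question]}

# Assumption: a hand-written example of the block Claude might send back.
tool_use = {
    "type": "tool_use",
    "id": "example_id",
    "name": "get_weather",
    "input": {"location": "San Francisco, California"},
}

# Your server runs the lookup and labels the result with the request's id.
tool_result = {
    "type": "tool_result",
    "tool_use_id": tool_use["id"],
    "content": json.dumps(fetch_weather(**tool_use["input"])),
}

# Second request: the question, Claude's tool request, and the fresh data.
second_request = {
    "tools": [weather_tool],
    "messages": [
        question,
        {"role": "assistant", "content": [tool_use]},
        {"role": "user", "content": [tool_result]},
    ],
}
print(json.dumps(second_request["messages"], indent=2))
```

The second request repeats the original question and Claude's tool request, so Claude sees both the question and the weather data when it writes the final answer. The matching id tells it which request the result belongs to.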

Key Benefits

  • Real-time Information: Access current data that wasn't available during Claude's training
  • External System Integration: Connect Claude to databases, APIs, and other services
  • Dynamic Responses: Provide answers based on the most up-to-date information available
  • Structured Interaction: Claude requests data in a predictable format that your code can parse and act on
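
External system integration and structured interaction tend to work together: a structured request is one your server can check before it touches a database. The following is a minimal sketch, assuming tool_use and tool_result blocks shaped like those of the Anthropic Messages API. The get_order_status tool, the orders table and its sample row, and the handle_order_request helper are hypothetical, and an in-memory SQLite database stands in for a real system.

```python
import sqlite3
from typing import Any

# Assumption: an in-memory database with one placeholder row.
db = sqlite3.connect(":memory:")
db.execute("CREATE TABLE orders (id TEXT PRIMARY KEY, status TEXT)")
db.execute("INSERT INTO orders VALUES (?, ?)", ("A100", "shipped"))

# Hypothetical tool definition.
order_tool = {
    "name": "get_order_status",
    "description": "Look up the status of an order by its id.",
    "input_schema": {
        "type": "object",
        "properties": {"order_id": {"type": "string"}},
        "required": ["order_id"],
    },
}


def handle_order_request(block: dict[str, Any]) -> dict[str, Any]:
    """Hypothetical helper: check required fields, query, and build a result."""
    result = {"type": "tool_result", "tool_use_id": block["id"]}
    required = order_tool["input_schema"]["required"]
    missing = [name for name in required if name not in block["input"]]
    if missing:
        # Report the problem instead of raising, so Claude can adjust.
        return {**result, "content": f"Missing: {', '.join(missing)}", "is_error": True}
    # A parameterized query keeps model-supplied text out of the SQL itself.
    row = db.execute(
        "SELECT status FROM orders WHERE id = ?", (block["input"]["order_id"],)
    ).fetchone()
    if row is None:
        return {**result, "content": "Order not found", "is_error": True}
    return {**result, "content": row[0]}


request = {
    "type": "tool_use",
    "id": "example_id",
    "name": "get_order_status",
    "input": {"order_id": "A100"},
}
print(handle_order_request(request)["content"])  # prints "shipped"
```

This check only confirms that required fields are present; a production server would likely validate types and permissions as well.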

Tool use transforms Claude from a static knowledge base into a dynamic assistant that can work with live data and external systems. This opens up possibilities for building applications that need both AI reasoning and access to current information.