Now it's time to get hands-on with the Anthropic Python SDK and make your first request to Claude through Vertex AI. We'll walk through three essential steps: installing the SDK, creating a client, and making your first API call.

Installing the Anthropic Python SDK

First, you'll need to install the Anthropic SDK with Vertex AI support. In your Jupyter notebook, run this magic command:

```python
%pip install "anthropic[vertex]<1"
```

The [vertex] extra installs the additional dependencies needed to connect to Google Cloud's Vertex AI platform, and <1 pins the SDK to a version below 1.0.
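
If you want to confirm that your notebook's kernel picked up a matching version, here is a minimal sketch using only the standard library. The satisfies_pin helper is hypothetical (not part of the SDK), and it assumes the version string starts with a numeric major version such as "0.x.y".

```python
from importlib.metadata import PackageNotFoundError, version


def satisfies_pin(version_string):
    """Hypothetical helper: True if the major version is below 1 (the "<1" pin)."""
    # Assumption: the text before the first dot is an integer major version.
    major = int(version_string.split(".")[0])
    return major < 1


try:
    # Look up the version installed in the current Python environment.
    installed = version("anthropic")
    print(f"anthropic {installed}, matches pin: {satisfies_pin(installed)}")
except PackageNotFoundError:
    print("anthropic is not installed in this environment")
```

If the reported version looks right but imports still behave like an older install, restarting the kernel usually helps.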

Creating an API Client

Next, import the AnthropicVertex class and create a client that sends requests through Vertex AI:

```python
from anthropic import AnthropicVertex

client = AnthropicVertex(region="global", project_id="your-project-id")
model = "claude-haiku-4-5@20251001"
```

Keep this model and package version for the whole course. Newer versions reject settings that later lessons teach, such as temperature and prefilled assistant messages.

Replace "your-project-id" with your Google Cloud project ID, which you can find in the Google Cloud Console's project selector. Storing the model name in a variable saves you from retyping it throughout your notebooks.
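
One way to avoid leaving the placeholder in by accident is to read the project ID from an environment variable and fail early when it is missing. This is a minimal sketch: the resolve_project_id helper, the MY_GCP_PROJECT_ID variable name, and the "demo-project-123" value are all hypothetical, chosen for illustration.

```python
import os

PLACEHOLDER = "your-project-id"


def resolve_project_id(env=os.environ):
    """Hypothetical helper: return the project ID, or raise if it was never set."""
    # MY_GCP_PROJECT_ID is a hypothetical variable name; use any name you like.
    project_id = env.get("MY_GCP_PROJECT_ID", PLACEHOLDER).strip()
    if not project_id or project_id == PLACEHOLDER:
        raise ValueError("Set MY_GCP_PROJECT_ID to your Google Cloud project ID")
    return project_id


# A plain dict stands in for the real environment; the ID is made up.
print(resolve_project_id({"MY_GCP_PROJECT_ID": "demo-project-123"}))  # prints demo-project-123
```

With the variable set, you could create the client with AnthropicVertex(region="global", project_id=resolve_project_id()), which also keeps the ID out of notebooks you share.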

Understanding the Create Function

Requests to Claude go through the client.messages.create function, which requires three parameters:

[Figure: annotated client.messages.create call with the "model", "max_tokens" (set to 1000), and "messages" parameters, described below.]

  • model - The name of the Claude model you want to use
  • max_tokens - An upper limit on the number of tokens in the response (Claude won't try to reach this number; it just won't exceed it)
  • messages - The conversation history you're sending to Claude

Think of max_tokens as a budget rather than a goal. If you set it to 1000, Claude writes whatever length of response it thinks is appropriate, but generation stops once the response reaches 1000 tokens, even if that leaves it unfinished.
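
To tell whether a response ran out of budget, you can inspect its stop_reason field, which is "max_tokens" when the limit was hit and "end_turn" when Claude finished on its own. The sketch below uses a hypothetical was_truncated helper and hand-built stand-in objects in place of real API responses, so it runs without credentials.

```python
from types import SimpleNamespace


def was_truncated(message):
    """Hypothetical helper: True if generation stopped at the max_tokens limit."""
    return message.stop_reason == "max_tokens"


# Stand-ins for real responses; only the stop_reason field is modeled here.
finished = SimpleNamespace(stop_reason="end_turn")
cut_off = SimpleNamespace(stop_reason="max_tokens")

print(was_truncated(finished))  # prints False
print(was_truncated(cut_off))   # prints True
```

When a real response comes back truncated, you might raise max_tokens or ask for a shorter answer.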

Understanding Messages

Messages represent the back-and-forth conversation between you and Claude, just like in a chat application:

[Figure: chat window where the user message asks "What is quantum computing?" and the assistant message is the AI reply defining it.]

There are two types of messages:

  • User messages - Content written by humans that you want to feed into Claude
  • Assistant messages - Content that Claude has generated and sent back to you
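
A conversation can be pictured as an ordered list that alternates between these two roles. In this minimal sketch, the make_message helper is hypothetical, and the assistant reply and follow-up question are made-up placeholder text rather than real model output.

```python
def make_message(role, text):
    """Hypothetical helper: build one message dictionary."""
    if role not in ("user", "assistant"):
        raise ValueError(f"Unsupported role: {role}")
    return {"role": role, "content": text}


conversation = [
    make_message("user", "What is quantum computing?"),
    # Placeholder text standing in for a reply Claude generated earlier.
    make_message("assistant", "Quantum computing uses qubits to process information."),
    # Hypothetical follow-up question from the user.
    make_message("user", "What is a qubit?"),
]

print([m["role"] for m in conversation])  # prints ['user', 'assistant', 'user']
```

The list runs oldest to newest, so the last user message is the one Claude responds to.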

Making Your First Request

Here's how to structure a basic request:

```python
message = client.messages.create(
    model=model,
    max_tokens=1000,
    messages=[
        {
            "role": "user",
            "content": "What is quantum computing? Answer in one sentence"
        }
    ]
)
```

Each message is a dictionary with a role (either "user" or "assistant") and content (the actual text).
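
Because the request is just three keyword arguments, you can assemble them as a plain dictionary and reuse the same shape for different prompts. This is a minimal sketch; build_request is a hypothetical helper, not part of the SDK, and it assumes a single-turn prompt.

```python
def build_request(prompt, model, max_tokens=1000):
    """Hypothetical helper: keyword arguments for a single-turn request."""
    return {
        "model": model,
        "max_tokens": max_tokens,
        # Assumption: one user message and no earlier conversation history.
        "messages": [{"role": "user", "content": prompt}],
    }


request = build_request(
    "What is quantum computing? Answer in one sentence",
    model="claude-haiku-4-5@20251001",
)
print(sorted(request))  # prints ['max_tokens', 'messages', 'model']
```

You would then send it with client.messages.create(**request), which unpacks the dictionary into the three parameters.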

Extracting the Response

When you run the request, you'll get back a response object that holds the generated content along with metadata such as the message ID, model name, stop reason, and token usage. To get just the text that Claude generated, use:

```python
message.content[0].text
```

The content field is a list of content blocks, so [0] selects the first block and .text returns its text. This gives you clean, readable output instead of the full response object. You'll use this pattern frequently when working with Claude's responses.
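
Indexing with [0] assumes the first content block is text and that it is the only one you need. A slightly more defensive sketch collects every block whose type is "text". The extract_text helper is hypothetical, and the response here is a hand-built stand-in with placeholder text, not real model output.

```python
from types import SimpleNamespace


def extract_text(message):
    """Hypothetical helper: join the text of every text block in a response."""
    return "".join(block.text for block in message.content if block.type == "text")


# Stand-in for a real response; only the content list is modeled here.
fake_message = SimpleNamespace(content=[
    SimpleNamespace(type="text", text="First part. "),
    SimpleNamespace(type="text", text="Second part."),
])

print(fake_message.content[0].text)  # only the first block's text
print(extract_text(fake_message))    # prints First part. Second part.
```

For a response with a single text block, both approaches return the same string.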