The Model Context Protocol (MCP) client is the communication bridge between your server and MCP servers. Think of it as your access point to all the tools an MCP server provides. When you need external functionality, the client handles the message passing and protocol details for you.

Transport Agnostic Communication

One of MCP's key strengths is that it is transport agnostic, which is a fancy way of saying the client and server can exchange the same messages over different communication channels. The most common setup runs the MCP client and the MCP server on the same machine, where they communicate through standard input/output.

[Figure: Our server holds the MCP client, which talks both ways over standard input/output with a GitHub MCP server running locally.]
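
To make the standard input/output setup concrete, here is a minimal sketch in which the client launches a server as a child process and exchanges one newline-delimited JSON-RPC message with it. The tiny server and the ping_over_stdio helper are hypothetical stand-ins, and the sketch skips the initialization handshake that a real MCP session starts with.

```python
import json
import subprocess
import sys

# Hypothetical stand-in for a local MCP server: it only answers "ping".
SERVER_SOURCE = """
import json, sys
for line in sys.stdin:
    request = json.loads(line)
    if request["method"] == "ping":
        reply = {"jsonrpc": "2.0", "id": request["id"], "result": {}}
        print(json.dumps(reply), flush=True)
"""


def ping_over_stdio() -> dict:
    """Hypothetical helper: send one request to a child process, read one reply."""
    with subprocess.Popen(
        [sys.executable, "-c", SERVER_SOURCE],
        stdin=subprocess.PIPE,
        stdout=subprocess.PIPE,
        text=True,
    ) as server:
        request = {"jsonrpc": "2.0", "id": 1, "method": "ping"}
        # One JSON message per line goes to the server's standard input.
        server.stdin.write(json.dumps(request) + "\n")
        server.stdin.flush()
        # The reply arrives as one line on the server's standard output.
        return json.loads(server.stdout.readline())


print(ping_over_stdio())  # {'jsonrpc': '2.0', 'id': 1, 'result': {}}
```

Because standard output carries the protocol messages, a server using this transport should send its own logging somewhere else, such as standard error.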

But you're not limited to that approach. MCP clients and servers can also connect over:

  • HTTP
  • WebSockets
  • Various other network protocols

[Figure: Our server contains the MCP client, which talks both ways with an MCP server for GitHub over WebSockets.]
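
One way to picture transport agnosticism is a client that depends only on "send a message" and "receive a message". The sketch below assumes that two-method interface; Transport, Client and InMemoryTransport are hypothetical names for illustration, not classes from an MCP SDK.

```python
import json
from collections import deque
from typing import Protocol


class Transport(Protocol):
    """Hypothetical interface: anything that can move serialized messages."""

    def send(self, message: str) -> None: ...

    def receive(self) -> str: ...


class Client:
    """Hypothetical client: builds JSON-RPC requests, ignores how they travel."""

    def __init__(self, transport: Transport) -> None:
        self._transport = transport
        self._next_id = 0

    def request(self, method: str) -> dict:
        self._next_id += 1
        message = {"jsonrpc": "2.0", "id": self._next_id, "method": method}
        self._transport.send(json.dumps(message))
        return json.loads(self._transport.receive())


class InMemoryTransport:
    """Hypothetical transport that answers every request with an empty result."""

    def __init__(self) -> None:
        self._replies: deque[str] = deque()

    def send(self, message: str) -> None:
        request = json.loads(message)
        reply = {"jsonrpc": "2.0", "id": request["id"], "result": {}}
        self._replies.append(json.dumps(reply))

    def receive(self) -> str:
        return self._replies.popleft()


client = Client(InMemoryTransport())
print(client.request("ping"))  # {'jsonrpc': '2.0', 'id': 1, 'result': {}}
```

In this design, moving to standard input/output, HTTP or WebSockets means writing another class with the same two methods; Client itself stays unchanged.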

Message Types

Once connected, the client and server exchange specific message types defined in the MCP specification. The main ones you'll work with are:

ListToolsRequest/ListToolsResult: The client asks the server "what tools do you provide?" and gets back a list of the available tools, including the inputs each one accepts.

[Figure: The MCP client in our server sends ListToolsRequest to a GitHub MCP server, which replies with ListToolsResult.]

CallToolRequest/CallToolResult: The client tells the server "run this specific tool with these arguments" and receives the execution results.

[Figure: Our server holds the MCP client, which sends a CallToolRequest to an MCP server for GitHub and gets back a CallToolResult.]
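
On the wire, these message types travel as JSON-RPC, using the methods tools/list and tools/call. The sketch below shows roughly what each pair looks like; the list_repositories tool, its schema and the repository names are made-up assumptions, and some fields are left out.

```python
# ListToolsRequest: "what tools do you provide?"
list_tools_request = {"jsonrpc": "2.0", "id": 1, "method": "tools/list"}

# ListToolsResult: each tool has a name, a description and a JSON Schema for its input.
list_tools_response = {
    "jsonrpc": "2.0",
    "id": 1,  # matches the request it answers
    "result": {
        "tools": [
            {
                "name": "list_repositories",  # hypothetical tool
                "description": "List the user's GitHub repositories",
                "inputSchema": {"type": "object", "properties": {}},
            }
        ]
    },
}

# CallToolRequest: "run this specific tool with these arguments".
call_tool_request = {
    "jsonrpc": "2.0",
    "id": 2,
    "method": "tools/call",
    "params": {"name": "list_repositories", "arguments": {}},
}

# CallToolResult: a list of content items plus an error flag.
call_tool_response = {
    "jsonrpc": "2.0",
    "id": 2,
    "result": {
        # Hypothetical repository names.
        "content": [{"type": "text", "text": "example/app\nexample/docs"}],
        "isError": False,
    },
}

tool_names = [tool["name"] for tool in list_tools_response["result"]["tools"]]
print(tool_names)  # ['list_repositories']
```

The id field is what lets the client match each result to the request that produced it.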

Real-World Example Flow

Let's walk through a complete example to see how these pieces work together. Imagine a user asks "What repositories do I have?" Here's the entire communication chain:

[Figure: Sequence diagram lifelines for the user, our server, the MCP client, the MCP server, GitHub and Claude, before any messages.]

The process starts when a user submits their question to your server. Before sending that question to Claude, your server needs the list of tools Claude can use.

[Figure: Sequence diagram of the user, our server, MCP client, MCP server, GitHub and Claude, with the user's question arrow to our server.]

Your server asks the MCP client for a tool list, which triggers a ListToolsRequest to the MCP server. The MCP server responds with a ListToolsResult describing its available tools, and the MCP client passes that list back to your server.

[Figure: Sequence diagram in which our server tells the MCP client it needs tools for Claude, followed by ListToolsRequest and ListToolsResult.]
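
Here is a minimal sketch of what the MCP client might do at this step. A server can split a long tool list into pages by returning a nextCursor, so the client repeats the request until none comes back. The list_all_tools helper, the fake server and the tool names are hypothetical.

```python
from typing import Callable


def list_all_tools(send: Callable[[dict], dict]) -> list[dict]:
    """Hypothetical helper: collect tools from every tools/list page."""
    tools: list[dict] = []
    cursor = None
    request_id = 0
    while True:
        request_id += 1
        request = {"jsonrpc": "2.0", "id": request_id, "method": "tools/list"}
        if cursor is not None:
            request["params"] = {"cursor": cursor}
        result = send(request)["result"]
        tools.extend(result["tools"])
        cursor = result.get("nextCursor")
        if cursor is None:  # no more pages
            return tools


def fake_server(request: dict) -> dict:
    """Hypothetical MCP server that returns its tools in two pages."""
    schema = {"type": "object"}
    if "params" not in request:
        result = {
            "tools": [{"name": "list_repositories", "inputSchema": schema}],
            "nextCursor": "page-2",
        }
    else:
        result = {"tools": [{"name": "list_issues", "inputSchema": schema}]}
    return {"jsonrpc": "2.0", "id": request["id"], "result": result}


names = [tool["name"] for tool in list_all_tools(fake_server)]
print(names)  # ['list_repositories', 'list_issues']
```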

Now your server has everything it needs for the initial Claude request: the user's question plus the available tools. Claude reviews the tools and decides it has to call one before it can answer the question.

[Figure: Sequence diagram of the tool list exchange, now adding an arrow labeled "Query + Tools" from our server to Claude.]
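
The "Query + Tools" step involves a small translation: MCP names a tool's schema inputSchema, while Claude's Messages API expects input_schema. A minimal sketch of the request body follows, assuming plain dictionaries; the helper name, the model placeholder, the max_tokens value and the sample tool are all illustrative.

```python
def build_claude_request(model: str, question: str, mcp_tools: list[dict]) -> dict:
    """Hypothetical helper: combine the user's question with the MCP tools."""
    tools = [
        {
            "name": tool["name"],
            "description": tool.get("description", ""),
            "input_schema": tool["inputSchema"],  # renamed key, same JSON Schema
        }
        for tool in mcp_tools
    ]
    return {
        "model": model,
        "max_tokens": 1024,  # arbitrary limit chosen for illustration
        "tools": tools,
        "messages": [{"role": "user", "content": question}],
    }


# Hypothetical tool, shaped like an entry in a ListToolsResult.
mcp_tools = [
    {
        "name": "list_repositories",
        "description": "List the user's GitHub repositories",
        "inputSchema": {"type": "object", "properties": {}},
    }
]

body = build_claude_request("YOUR_MODEL_ID", "What repositories do I have?", mcp_tools)
print(sorted(body["tools"][0]))  # ['description', 'input_schema', 'name']
```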

Claude responds with a tool use request. Your server recognizes this and asks the MCP client to execute the tool with Claude's specified arguments.

[Figure: Sequence diagram in which, after the tool list exchange, our server sends "Query + Tools" to Claude, which replies "ToolUse".]
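
How does your server recognize a tool use request? Claude's response has a stop_reason of "tool_use" and contains tool_use content blocks with the tool's name and input. The sketch below maps those blocks to CallToolRequest messages; the helper, the sample response and its id are hypothetical.

```python
def to_call_tool_requests(claude_response: dict, first_id: int = 1) -> list[dict]:
    """Hypothetical helper: one tools/call request per tool_use block."""
    if claude_response["stop_reason"] != "tool_use":
        return []  # Claude did not ask for a tool
    blocks = [b for b in claude_response["content"] if b["type"] == "tool_use"]
    return [
        {
            "jsonrpc": "2.0",
            "id": first_id + offset,
            "method": "tools/call",
            # Claude's "input" becomes MCP's "arguments".
            "params": {"name": block["name"], "arguments": block["input"]},
        }
        for offset, block in enumerate(blocks)
    ]


# Hypothetical response, trimmed to the fields the helper reads.
claude_response = {
    "stop_reason": "tool_use",
    "content": [
        {"type": "text", "text": "Let me look that up."},
        {"type": "tool_use", "id": "toolu_example", "name": "list_repositories", "input": {}},
    ],
}

calls = to_call_tool_requests(claude_response)
print(calls[0]["params"])  # {'name': 'list_repositories', 'arguments': {}}
```

The helper returns a list because a single response can contain more than one tool_use block.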

The MCP client sends a CallToolRequest to the MCP server, which then makes the actual API call to GitHub to fetch the user's repositories.

[Figure: Sequence diagram of the flow through a CallToolRequest from the MCP client to the MCP server, then its request to GitHub.]

GitHub returns the repository data, which the MCP server wraps in a CallToolResult and sends to the MCP client. The client hands the result to your server, which can now make a follow-up request to Claude.

[Figure: Sequence diagram of messages among the user, our server, MCP client, MCP server, Claude and GitHub, up to the tool result.]
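
Seen from the MCP server's side, the work is: call GitHub, then wrap the answer. This minimal sketch assumes GitHub's GET /user/repos endpoint and reads only its first page. The function names, the list_repositories tool and the sample repositories are hypothetical, and the usage example swaps in a stub so nothing touches the network.

```python
import json
import urllib.request
from typing import Callable


def fetch_repos(token: str) -> list[dict]:
    """Hypothetical helper: first page of the authenticated user's repositories."""
    request = urllib.request.Request(
        "https://api.github.com/user/repos",
        headers={
            "Authorization": f"Bearer {token}",
            "Accept": "application/vnd.github+json",
        },
    )
    with urllib.request.urlopen(request, timeout=10) as response:
        return json.load(response)


def handle_call_tool(request: dict, fetch: Callable[[], list[dict]]) -> dict:
    """Hypothetical handler: run the tool and wrap its output in a CallToolResult."""
    reply = {"jsonrpc": "2.0", "id": request["id"]}
    name = request["params"]["name"]
    if name != "list_repositories":
        # An unknown tool is reported as a JSON-RPC protocol error.
        reply["error"] = {"code": -32602, "message": f"Unknown tool: {name}"}
        return reply
    try:
        text = "\n".join(repo["full_name"] for repo in fetch())
        is_error = False
    except OSError as error:  # urllib's network and HTTP errors subclass OSError
        text, is_error = f"GitHub request failed: {error}", True
    reply["result"] = {"content": [{"type": "text", "text": text}], "isError": is_error}
    return reply


call = {
    "jsonrpc": "2.0",
    "id": 2,
    "method": "tools/call",
    "params": {"name": "list_repositories", "arguments": {}},
}
# Stub with made-up data; a real server would pass lambda: fetch_repos(token).
reply = handle_call_tool(call, lambda: [{"full_name": "example/app"}])
print(reply["result"]["content"][0]["text"])  # example/app
```

Reporting a failed GitHub call with isError, rather than crashing, lets the failure travel back to Claude like any other result.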

In the final step, your server sends the tool results to Claude as part of a user message. Claude now has the information it needs to write a complete response about the user's repositories, and your server returns that response to the user.
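
The follow-up request repeats the conversation so far, including Claude's own tool use turn, and adds a tool_result block that points back to the tool_use id. A minimal sketch, assuming the tool returned only text content; the helper name, the id and the repository names are hypothetical.

```python
def append_tool_result(
    messages: list[dict],
    assistant_content: list[dict],
    tool_use_id: str,
    call_result: dict,
) -> list[dict]:
    """Hypothetical helper: extend the conversation with a CallToolResult."""
    # Assumption: only text items matter; other content types are dropped.
    text = "\n".join(
        item["text"] for item in call_result["content"] if item["type"] == "text"
    )
    tool_result = {
        "type": "tool_result",
        "tool_use_id": tool_use_id,  # ties the result to Claude's request
        "content": text,
        "is_error": call_result.get("isError", False),
    }
    return messages + [
        {"role": "assistant", "content": assistant_content},
        {"role": "user", "content": [tool_result]},
    ]


history = [{"role": "user", "content": "What repositories do I have?"}]
tool_use = [
    {"type": "tool_use", "id": "toolu_example", "name": "list_repositories", "input": {}}
]
result = {"content": [{"type": "text", "text": "example/app"}], "isError": False}

follow_up = append_tool_result(history, tool_use, "toolu_example", result)
print([message["role"] for message in follow_up])  # ['user', 'assistant', 'user']
```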

[Figure: Sequence diagram of the whole flow between the user, our server, MCP client, MCP server, Claude and GitHub, described above.]
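
From your server's point of view, the whole flow can be sketched as a loop that ends when Claude stops asking for tools. Everything named here (answer, FakeMCPClient, fake_claude, the tool and the repositories) is a hypothetical stub standing in for a real MCP client and a real Claude call.

```python
from typing import Callable


class FakeMCPClient:
    """Hypothetical MCP client backed by canned data instead of a server."""

    def list_tools(self) -> list[dict]:
        return [{"name": "list_repositories", "inputSchema": {"type": "object"}}]

    def call_tool(self, name: str, arguments: dict) -> str:
        return "example/app, example/docs"


def fake_claude(messages: list[dict], tools: list[dict]) -> dict:
    """Hypothetical Claude: requests a tool first, then answers from its result."""
    last = messages[-1]["content"]
    if isinstance(last, str):  # the user's original question
        block = {
            "type": "tool_use",
            "id": "toolu_example",
            "name": tools[0]["name"],
            "input": {},
        }
        return {"stop_reason": "tool_use", "content": [block]}
    text = f"You have: {last[0]['content']}"
    return {"stop_reason": "end_turn", "content": [{"type": "text", "text": text}]}


def answer(question: str, mcp: FakeMCPClient, claude: Callable, max_turns: int = 5) -> str:
    """Hypothetical server logic for one user question."""
    tools = [
        {"name": tool["name"], "input_schema": tool["inputSchema"]}
        for tool in mcp.list_tools()
    ]
    messages = [{"role": "user", "content": question}]
    for _ in range(max_turns):  # cap the loop so it cannot run forever
        response = claude(messages, tools)
        if response["stop_reason"] != "tool_use":
            return "".join(b["text"] for b in response["content"] if b["type"] == "text")
        results = [
            {
                "type": "tool_result",
                "tool_use_id": block["id"],
                "content": mcp.call_tool(block["name"], block["input"]),
            }
            for block in response["content"]
            if block["type"] == "tool_use"
        ]
        messages.append({"role": "assistant", "content": response["content"]})
        messages.append({"role": "user", "content": results})
    raise RuntimeError("Claude kept requesting tools")


print(answer("What repositories do I have?", FakeMCPClient(), fake_claude))
# You have: example/app, example/docs
```

A loop fits better than two fixed calls because Claude may request another tool after seeing the first result.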

Yes, this flow involves many steps, but understanding it prepares you to implement your own MCP clients and servers. Each component has a specific role, and the standardized message types stay the same regardless of the underlying transport mechanism.