Now that we've built our MCP server, let's review the three core primitives and when to use each one. The key questions are who controls each primitive and what purpose it serves in your application.

[Figure: Tools, resources and prompts compared. Claude controls tools, our app controls resources, and the user controls prompts.]

Tools: Model-Controlled

Tools are controlled by Claude. The model decides when to call these functions, your app forwards each call to the MCP server, and Claude uses the results directly to accomplish its task.

Use tools when you want to give Claude additional capabilities. For example, if you ask Claude to calculate the square root of 3 using JavaScript and a JavaScript execution tool is available, Claude can decide on its own to call that tool to get an accurate answer.
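
Here's a minimal sketch of that flow. It swaps the JavaScript execution tool for a simpler, hypothetical square_root tool, and it uses plain dictionaries shaped like MCP's tool definition and tools/call result rather than an SDK. The handle_tools_call function and the hard-coded model_choice are assumptions for illustration; in a real app, that choice would come back in Claude's response.

```python
import math

# Hypothetical tool definition. Claude reads the description and schema
# to decide whether and how to call the tool.
SQRT_TOOL = {
    "name": "square_root",
    "description": "Return the square root of a non-negative number.",
    "inputSchema": {
        "type": "object",
        "properties": {"value": {"type": "number"}},
        "required": ["value"],
    },
}


def handle_tools_call(params):
    """Hypothetical server-side handler for a tools/call request."""
    if params["name"] != SQRT_TOOL["name"]:
        raise ValueError(f"Unknown tool: {params['name']}")
    value = params["arguments"]["value"]
    if value < 0:
        # Report the problem as a result so the model can see it and adjust.
        text, is_error = "value must be non-negative", True
    else:
        text, is_error = str(math.sqrt(value)), False
    return {"content": [{"type": "text", "text": text}], "isError": is_error}


# Assumption: stand-in for the call Claude chose to make.
model_choice = {"name": "square_root", "arguments": {"value": 3}}
result = handle_tools_call(model_choice)
print(result["content"][0]["text"])  # prints 1.7320508075688772
```

Notice that the handler never picks the tool or its arguments. It only runs what the model asked for and hands the result back.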

Resources: App-Controlled

Resources are controlled by your application code. Your app decides when to fetch resource data and how to use it, typically to populate the UI or to add context to conversations.

Use resources when you need to get data into your app. Common examples include:

  • Populating autocomplete options in your UI
  • Adding context to messages before sending them to Claude
  • Displaying lists of available documents or files

In our project, we used resources to fetch autocomplete suggestions and to augment prompts with additional context.
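
Both uses might look roughly like the sketch below. It is not our project's code: the docs:// URIs, the sample documents, the @mention convention, and all three function names are assumptions, and read_resource is an in-memory stand-in that returns a dictionary shaped like an MCP resources/read result.

```python
import json

# Hypothetical document store and URI scheme.
DOCS = {"plan.md": "Ship in two phases.", "notes.txt": "Review on Friday."}
LIST_URI = "docs://documents"


def read_resource(uri):
    """Hypothetical stand-in for a resources/read request."""
    if uri == LIST_URI:
        mime, text = "application/json", json.dumps(sorted(DOCS))
    elif uri.startswith(LIST_URI + "/"):
        mime, text = "text/plain", DOCS[uri[len(LIST_URI) + 1:]]
    else:
        raise ValueError(f"Unknown resource: {uri}")
    return {"contents": [{"uri": uri, "mimeType": mime, "text": text}]}


def autocomplete(prefix):
    """App code: fetch the document list and filter it for the UI."""
    names = json.loads(read_resource(LIST_URI)["contents"][0]["text"])
    return [name for name in names if name.startswith(prefix)]


def add_context(message):
    """App code: append the text of each @mentioned document to the message."""
    parts = [message]
    for word in message.split():
        if word.startswith("@"):
            item = read_resource(f"{LIST_URI}/{word[1:]}")["contents"][0]
            parts.append(f"[{word[1:]}] {item['text']}")
    return "\n".join(parts)


print(autocomplete("pl"))  # prints ['plan.md']
print(add_context("Summarize @plan.md"))
```

Every read here is triggered by application logic. Claude sees only the finished message, after the app has already decided what to include.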

Prompts: User-Controlled

Prompts are triggered by user actions. Users decide when to run these predefined workflows through UI interactions like button clicks, menu selections, or slash commands.

Use prompts for workflows that users should be able to trigger on demand. They work well for:

  • Predefined conversation starters
  • Common task templates
  • Specialized workflows optimized for specific use cases
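
As a rough sketch, here's how a slash command could trigger a task template. The summarize prompt, its doc_id argument, the one-argument command syntax, and both function names are assumptions for illustration; get_prompt returns a dictionary shaped like an MCP prompts/get result.

```python
# Hypothetical prompt template, written once and reused by every user.
PROMPTS = {
    "summarize": {
        "description": "Summarize a document",
        "template": "Summarize the document {doc_id} in three bullet points.",
    },
}


def get_prompt(name, arguments):
    """Hypothetical stand-in for a prompts/get request."""
    prompt = PROMPTS[name]
    text = prompt["template"].format(**arguments)
    return {
        "description": prompt["description"],
        "messages": [{"role": "user", "content": {"type": "text", "text": text}}],
    }


def handle_user_input(line):
    """Run a prompt only when the user types a slash command."""
    if not line.startswith("/"):
        # Ordinary chat input passes through as a normal user message.
        return [{"role": "user", "content": {"type": "text", "text": line}}]
    # Assumption: commands take the form "/name doc_id".
    name, _, doc_id = line[1:].partition(" ")
    return get_prompt(name, {"doc_id": doc_id.strip()})["messages"]


messages = handle_user_input("/summarize plan.md")
print(messages[0]["content"]["text"])
# prints Summarize the document plan.md in three bullet points.
```

A button click or menu selection could call get_prompt the same way; only the trigger changes.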

Real-World Examples

You can see all three primitives in action in Claude's official interface. The conversation starter buttons below the chat input are examples of prompts: user-controlled workflows that begin predefined interactions.

[Figure: Claude chat input with "Career chat" and "Connect apps" starter buttons and an open menu including "Add from Google Drive".]

The "Add from Google Drive" option demonstrates resources. When you select it, the application fetches a list of your documents and displays them in the UI. The app, not the model, makes that request, and the data serves the interface.

When you ask Claude to perform calculations or execute code, you're seeing tools at work. Claude decides on its own to use an available tool, such as JavaScript execution, to provide accurate results.

[Figure: The three MCP server primitives compared. Claude controls tools, our app controls resources, and the user controls prompts.]

Choosing the Right Primitive

Here's a quick decision guide:

  • Need to extend Claude's capabilities? Use tools
  • Need data for your app's UI or context? Use resources
  • Want to offer predefined workflows to users? Use prompts
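
One way to make the guide concrete is to pair each answer with the MCP requests a client sends to discover and use that primitive. The method names come from the MCP specification; the Primitive class, the need labels, and the choose function are hypothetical helpers for this sketch.

```python
from dataclasses import dataclass


@dataclass(frozen=True)
class Primitive:
    """Hypothetical record describing one MCP server primitive."""
    name: str
    controlled_by: str  # who decides when it gets used
    list_method: str    # request that discovers what the server offers
    use_method: str     # request that uses one item


# Assumption: these short keys paraphrase the three questions in the guide.
GUIDE = {
    "extend_model": Primitive("tools", "model", "tools/list", "tools/call"),
    "app_data": Primitive("resources", "app", "resources/list", "resources/read"),
    "user_workflow": Primitive("prompts", "user", "prompts/list", "prompts/get"),
}


def choose(need):
    """Hypothetical lookup from a need to the matching primitive."""
    if need not in GUIDE:
        raise ValueError(f"Unknown need: {need}")
    return GUIDE[need]


for need in GUIDE:
    p = choose(need)
    print(f"{need}: {p.name} ({p.controlled_by}-controlled) via {p.use_method}")
```

The client sends all of these requests. What differs is whose decision causes each one to be sent.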

Remember, these are high-level guidelines to help you choose the right approach for your needs. Each primitive serves a different part of your application: tools serve the model, resources serve your app, and prompts serve your users.