In a prompt evaluation workflow, graders provide measurable signals about output quality. A grader takes a model's output and returns a score, typically a number from 1 (poor quality) to 10 (high quality).

Types of Graders

[Figure: Code, model, and human graders compared. Model and human graders can also compare two versions of an output.]

There are three main approaches to grading model outputs:

  • Code graders - Programmatically evaluate outputs using custom code
  • Model graders - Use another AI model to assess the quality
  • Human graders - Have people manually review and score outputs

Code Graders

Code graders can run any check you can express in code. Common uses include:

  • Checking output length
  • Verifying that the output does or doesn't contain certain words
  • Validating JSON, Python, or regex syntax
  • Computing readability scores to confirm an appropriate reading level
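
As a minimal sketch of the length and word checks, here is one way a code grader could look. The function name, the 50-word limit, the banned-word list, and the mapping onto 1, 5, and 10 are all illustrative assumptions; you would choose values that fit your own prompt.

```python
import re


def grade_length_and_words(output, max_words=50, banned=("sorry", "unfortunately")):
    """Hypothetical code grader: 10 if both checks pass, 5 if one does, 1 if neither."""
    # Split into lowercase words so the banned-word check ignores case and punctuation.
    words = re.findall(r"[\w']+", output.lower())

    short_enough = len(words) <= max_words             # length check (assumed limit)
    clean = not any(word in words for word in banned)  # word check (assumed list)

    # Booleans add up as 0 or 1, giving the number of checks that passed.
    return {2: 10, 1: 5, 0: 1}[short_enough + clean]


print(grade_length_and_words("Use a list comprehension."))  # 10
print(grade_length_and_words("Sorry, I cannot help."))      # 5
```

Because the logic is deterministic, the same output always receives the same score.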

Model Graders

Model graders make an additional API call that asks a model to evaluate the output, so they can judge qualities that are hard to express in code. They're useful for assessing:

  • Response quality
  • Quality of instruction following
  • Completeness
  • Helpfulness
  • Safety

Human Graders

Human graders provide the most flexibility, since people can evaluate a response against any criterion. The downside is that manual review is time-consuming and tedious.

Defining Evaluation Criteria

[Figure: "How will we know if our prompt is producing good outputs?", answered by three evaluation criteria.]

Before implementing any grader, you need clear evaluation criteria. For a code generation prompt, you might focus on:

  • Format - Should return only Python, JSON, or Regex without explanation
  • Valid Syntax - Produced code should have valid syntax
  • Task Following - Response should directly address the user's task with accurate code

[Figure: "Format" and "Valid Syntax" grouped under a code grader, and "Task Following" under a model grader.]

The first two criteria suit code graders because they can be checked mechanically. Task following requires judging whether the code actually solves the user's problem, so it is better suited to a model grader.
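
The syntax criterion can be sketched with the standard library's own parsers. This example assumes each test case tells you which format to expect; the grade_syntax name, the format labels, and the pass/fail scores of 10 and 1 are illustrative choices.

```python
import ast
import json
import re

# Assumed format labels, each mapped to a parser and the errors it raises on bad input.
VALIDATORS = {
    "json": (json.loads, (json.JSONDecodeError,)),
    "python": (ast.parse, (SyntaxError, ValueError)),
    "regex": (re.compile, (re.error,)),
}


def grade_syntax(output, expected_format):
    """Hypothetical code grader: 10 if the output parses, 1 if it does not."""
    parse, errors = VALIDATORS[expected_format]
    try:
        # These calls only parse or compile the text; the generated code is not run.
        parse(output.strip())
    except errors:
        return 1
    return 10


print(grade_syntax('{"region": "us-east-1"}', "json"))  # 10
print(grade_syntax("Here is the JSON: {}", "json"))     # 1
print(grade_syntax("[a-z", "regex"))                    # 1
```

For JSON and Python, surrounding explanation usually breaks parsing, so this check also catches many format violations. Plain prose is often a valid regex, so that format would likely need a separate check.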

Implementing a Model Grader

Model graders are often the easiest to implement. Here's a basic structure:

python
import json

def grade_by_model(test_case, output):
    """Ask a model to grade `output` and return its evaluation as a dict."""
    eval_prompt = f"""
    You are an expert code reviewer. Evaluate this AI-generated solution.

    Task: {test_case["task"]}
    Solution: {output}

    Provide your evaluation as a structured JSON object with:
    - "strengths": An array of 1-3 key strengths
    - "weaknesses": An array of 1-3 key areas for improvement
    - "reasoning": A concise explanation of your assessment
    - "score": A number between 1-10
    """

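    # add_user_message, add_assistant_message, and chat are helpers defined elsewhere
    messages = []
    add_user_message(messages, eval_prompt)
    # Prefill the reply with an opening JSON code fence so the model starts with JSON
    add_assistant_message(messages, "```json")
    # Stop at the closing fence so only the JSON text is returned
    eval_text = chat(messages, stop_sequences=["```"])
    return json.loads(eval_text)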

[Figure: The grading prompt asks for "strengths" and "weaknesses" arrays of 1 to 3 items, "reasoning", and a "score" from 1 to 10.]
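
The helpers that grade_by_model calls aren't shown here, so the sketch below uses assumed versions of them to illustrate why the prefilled message and the stop sequence leave clean JSON behind. The role/content message shape is an assumption, and fake_chat is a hypothetical stand-in that returns canned text instead of calling a model.

```python
import json

FENCE = "`" * 3  # the three-backtick code fence marker


def add_user_message(messages, text):
    # Assumed helper: append a user turn to the conversation.
    messages.append({"role": "user", "content": text})


def add_assistant_message(messages, text):
    # Assumed helper: append an assistant turn for the model to continue from.
    messages.append({"role": "assistant", "content": text})


def fake_chat(messages, stop_sequences=()):
    """Hypothetical stand-in for chat(): ignores messages, returns canned text."""
    # What a model might write after the prefilled opening fence.
    reply = '\n{"reasoning": "Correct and concise.", "score": 8}\n' + FENCE + "\nHope this helps!"
    # Simulate stop sequences by cutting the reply at the first match.
    for stop in stop_sequences:
        reply = reply.split(stop, 1)[0]
    return reply


messages = []
add_user_message(messages, "Evaluate this solution.")
add_assistant_message(messages, FENCE + "json")
grade = json.loads(fake_chat(messages, stop_sequences=[FENCE]))
print(grade["score"])  # 8
```

Without the stop sequence, the closing fence and trailing remark would stay in the reply and json.loads would fail.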

The grading prompt should be comprehensive and include:

  • Clear role definition for the grader
  • The original task
  • The AI-generated solution to evaluate
  • Specific output format requirements

Ask for more than just a score. Requesting strengths, weaknesses, and reasoning alongside the number makes the model justify its verdict, which discourages it from defaulting to a middling score like 6.
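
Since the grader's reply is itself model output, it may be worth checking that it matches the requested structure before trusting the score. This is a minimal sketch: the field names and ranges come from the grading prompt, while the parse_grade name and the choice to raise ValueError are assumptions.

```python
import json


def parse_grade(eval_text):
    """Hypothetical helper: parse a grader reply and check the requested fields."""
    grade = json.loads(eval_text)
    if not isinstance(grade, dict):
        raise ValueError("grade must be a JSON object")

    # The prompt asks for 1-3 strengths and 1-3 weaknesses.
    for key in ("strengths", "weaknesses"):
        items = grade.get(key)
        if not isinstance(items, list) or not 1 <= len(items) <= 3:
            raise ValueError(f"{key} must be a list of 1-3 items")

    reasoning = grade.get("reasoning")
    if not isinstance(reasoning, str) or not reasoning.strip():
        raise ValueError("reasoning must be a non-empty string")

    # bool is a subclass of int in Python, so reject it explicitly.
    score = grade.get("score")
    if isinstance(score, bool) or not isinstance(score, (int, float)) or not 1 <= score <= 10:
        raise ValueError("score must be a number from 1 to 10")

    return grade


reply = '{"strengths": ["clear"], "weaknesses": ["no tests"], "reasoning": "Works.", "score": 7}'
print(parse_grade(reply)["score"])  # 7
```

Raising an error on a malformed reply keeps an invalid score from slipping into your results unnoticed.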

Integrating Graders into Your Workflow

Once you have a grader function, integrate it into your test case runner:

python
def run_test_case(test_case):
    """Run the prompt on one test case and grade the result."""
    # run_prompt (defined elsewhere) returns the model's output for this test case
    output = run_prompt(test_case)

    # Call the model grader
    model_grade = grade_by_model(test_case, output)
    score = model_grade["score"]
    reasoning = model_grade["reasoning"]

    return {
        "output": output,
        "test_case": test_case,
        "score": score,
        "reasoning": reasoning,
    }
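
This runner uses only the model grader. If you also have a code grader for format and syntax, one possible way to fold both into a single score is a weighted average. In this sketch, the function name, the equal default weighting, and the lambda stand-ins are all assumptions made so the example runs without an API call.

```python
def run_combined_test_case(test_case, run_prompt, model_grader, code_grader, model_weight=0.5):
    """Hypothetical runner that blends a model score with a code score."""
    output = run_prompt(test_case)

    model_grade = model_grader(test_case, output)  # dict with "score" and "reasoning"
    code_score = code_grader(test_case, output)    # number from 1 to 10

    # Weighted average; the 50/50 default is an assumption, not a recommendation.
    score = model_weight * model_grade["score"] + (1 - model_weight) * code_score

    return {
        "output": output,
        "test_case": test_case,
        "score": score,
        "reasoning": model_grade["reasoning"],
    }


# Stand-ins with fixed return values, for illustration only.
result = run_combined_test_case(
    {"task": "Return an empty JSON object"},
    run_prompt=lambda case: "{}",
    model_grader=lambda case, output: {"score": 8, "reasoning": "Correct."},
    code_grader=lambda case, output: 10,
)
print(result["score"])  # 9.0
```

Passing the graders in as arguments makes it easy to test the runner with fixed values before spending API calls.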

After running all test cases, average the scores to get a single metric for your prompt's performance:

python
from statistics import mean

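def run_eval(dataset):
    """Grade every test case in a non-empty dataset and print the average score."""
    results = []
    for test_case in dataset:
        result = run_test_case(test_case)
        results.append(result)

    # Summarize the whole run as one number
    average_score = mean([result["score"] for result in results])
    print(f"Average score: {average_score}")

    return results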

This gives you a concrete number to improve. Model graders can be inconsistent and often benefit from more specific guidance in the grading prompt, but they provide a measurable starting point that you can iterate on.
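
One way to see how consistent a model grader is would be to grade the same output several times and look at the spread. The sketch below assumes a grader with the same signature as grade_by_model; grade_repeatedly, the three-run default, and the canned scores are hypothetical.

```python
from statistics import mean, stdev


def grade_repeatedly(grader, test_case, output, runs=3):
    """Hypothetical helper: grade one output several times and summarize the scores."""
    if runs < 2:
        raise ValueError("stdev needs at least two runs")
    scores = [grader(test_case, output)["score"] for _ in range(runs)]
    # The mean smooths out noise; the sample standard deviation shows how much there is.
    return {"scores": scores, "mean": mean(scores), "stdev": stdev(scores)}


# Stand-in grader that replays made-up scores instead of calling a model.
canned_scores = iter([6, 8, 7])


def fake_grader(test_case, output):
    return {"score": next(canned_scores)}


summary = grade_repeatedly(fake_grader, {"task": "example"}, "some output")
print(summary["scores"])  # [6, 8, 7]
```

A large spread suggests the grading prompt leaves too much room for interpretation. Each extra run costs another API call.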