Multi-turn conversations

Lesson 4 · 7 min

When working with Claude through the Anthropic API, there's one crucial concept to understand: Claude doesn't keep your conversation history between requests. Each request is independent, and Claude sees only the messages included in that request.

[Figure: a chat window in which a user asks "What's quantum computing? Answer in one sentence." and then "Write another sentence", and each message is answered.]

So if you want a multi-turn conversation in which Claude can use context from earlier messages, you need to manage the conversation state yourself.

The Problem with Stateless Conversations

Let's say you ask Claude "What is quantum computing?" and get a good response. Then you send a new request containing only "Write another sentence". Claude has no idea what you're referring to, because the quantum computing discussion isn't part of that request. It can only guess, so you may well get a sentence about an unrelated topic.
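
You can see the effect without calling the API at all. Here is a minimal sketch, assuming a hypothetical fake_claude function that stands in for a stateless request: it keeps nothing between calls and can only look at the messages it is handed. It models what context is visible, not how Claude actually generates text.

```python
def fake_claude(messages):
    """Hypothetical stand-in for a stateless API call (not part of any SDK)."""
    # The only context available is the text inside this one request
    visible_text = " ".join(m["content"] for m in messages).lower()
    if "quantum computing" in visible_text:
        return "Topic: quantum computing"
    return "Topic: unknown"


# Two separate requests, each carrying a single user message
first = fake_claude([{"role": "user", "content": "What is quantum computing?"}])
second = fake_claude([{"role": "user", "content": "Write another sentence"}])

print(first)   # Topic: quantum computing
print(second)  # Topic: unknown
```

The second call loses the topic because nothing from the first call was passed along.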

[Figure: the Anthropic API and Claude do not store any messages, so to have a "conversation" you need the two things listed below.]

How Multi-Turn Conversations Work

To maintain conversation context, you need to do two things:

  • Manually maintain a list of all messages in your code
  • Send the complete message history with every request

[Figure: a user message goes to Claude, and the assistant reply starting "Quantum computing is a method" joins the message list.]

Here's the flow that actually works:

  1. Send your initial user message to Claude
  2. Take Claude's response and add it to your message list as an assistant message
  3. Add your follow-up question as another user message
  4. Send the entire conversation history to Claude

[Figure: messages in the request. The user question, Claude's assistant reply, and the follow-up user message all go to Claude at once.]
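
The four steps above can be sketched as plain list operations. This example makes no network call: the reply text is a placeholder, and first_request and second_request are hypothetical names for the message lists you would send in steps 1 and 4.

```python
messages = []

# Step 1: the first request contains only the initial user message
messages.append({"role": "user", "content": "What is quantum computing?"})
first_request = list(messages)  # snapshot of what step 1 would send

# Step 2: record the reply (placeholder text, assumed for illustration)
messages.append({"role": "assistant", "content": "<Claude's first reply>"})

# Step 3: add the follow-up as another user message
messages.append({"role": "user", "content": "Write another sentence"})

# Step 4: the second request contains the entire history
second_request = list(messages)  # snapshot of what step 4 would send

print([m["role"] for m in first_request])   # ['user']
print([m["role"] for m in second_request])  # ['user', 'assistant', 'user']
```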

Building Helper Functions

To make conversation management easier, you can create three helper functions:

python
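model = "your-model-name"  # placeholder: set this to the Claude model you use

def add_user_message(messages, text):
    # Append the user's turn to the history in place
    user_message = {"role": "user", "content": text}
    messages.append(user_message)

def add_assistant_message(messages, text):
    # Append Claude's turn to the history in place
    assistant_message = {"role": "assistant", "content": text}
    messages.append(assistant_message)

def chat(messages):
    # Send the complete history with every request
    message = client.messages.create(
        model=model,
        max_tokens=1000,
        messages=messages,
    )
    # Assumes the first content block in the response is text
    return message.content[0].text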

Putting It All Together

Here's how you use these functions to maintain a conversation:

python
# Start with an empty message list
messages = []

# Add the initial user question
add_user_message(messages, "Define quantum computing in one sentence")

# Get Claude's response
answer = chat(messages)

# Add Claude's response to the conversation history
add_assistant_message(messages, answer)

# Add a follow-up question
add_user_message(messages, "Write another sentence")

# Get the follow-up response with full context
final_answer = chat(messages)

Now Claude will understand that "Write another sentence" refers to expanding on the quantum computing definition, because you've provided the complete conversation context.
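
The same pattern repeats for any number of turns, so one way to extend it is a loop. In this sketch, run_conversation is a hypothetical helper, and fake_chat is a stub that reports how many messages it received so the example runs offline.

```python
def run_conversation(prompts, chat):
    """Hypothetical helper: send each prompt along with the full history."""
    messages = []
    for prompt in prompts:
        messages.append({"role": "user", "content": prompt})
        answer = chat(messages)  # every call receives all earlier turns
        messages.append({"role": "assistant", "content": answer})
    return messages


def fake_chat(messages):
    """Offline stub (assumption): reports the request size instead of calling Claude."""
    return f"Received {len(messages)} message(s)"


history = run_conversation(
    [
        "Define quantum computing in one sentence",
        "Write another sentence",
        "Write one more",
    ],
    fake_chat,
)

replies = [m["content"] for m in history if m["role"] == "assistant"]
print(replies)
# ['Received 1 message(s)', 'Received 3 message(s)', 'Received 5 message(s)']
```

Each turn adds one user message and one assistant message, so each request is two messages longer than the one before it. Passing the real chat function in place of fake_chat should run the same loop against the API.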

Key Takeaways

Remember that every API call to Claude is independent. If you want conversational context, you must:

  • Store all messages locally in your application
  • Send the complete message history with each request
  • Properly format messages with "user" and "assistant" roles
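
An easy mistake is forgetting to store Claude's reply before adding the next question. A small check can catch that before you send a request. The is_ready_to_send function here is hypothetical, and it assumes the strict user, assistant, user pattern used in this lesson, which may be stricter than what the API itself accepts.

```python
def is_ready_to_send(messages):
    """Hypothetical check: roles alternate, starting and ending with "user"."""
    # An alternating history that starts and ends with "user" has odd length
    if len(messages) % 2 == 0:
        return False
    for index, message in enumerate(messages):
        expected_role = "user" if index % 2 == 0 else "assistant"
        if message.get("role") != expected_role or not message.get("content"):
            return False
    return True


complete = [
    {"role": "user", "content": "Define quantum computing in one sentence"},
    {"role": "assistant", "content": "<Claude's first reply>"},  # placeholder
    {"role": "user", "content": "Write another sentence"},
]
# The same history with the assistant turn left out
missing_reply = [complete[0], complete[2]]

print(is_ready_to_send(complete))       # True
print(is_ready_to_send(missing_reply))  # False
```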

You'll reuse these helper functions throughout your work with Claude. They take care of the message bookkeeping, which makes it much easier to build applications that feel like natural conversations rather than isolated question-and-answer exchanges.