Multi-turn conversations with tools

Lesson 27 · 10 min

When your application offers multiple tools, Claude may need to call several of them in sequence to answer a single user question. For example, if a user asks "What day is 103 days from today?", Claude must first get the current date and then add 103 days to it.

[Figure: four messages between our server and Claude, with the full message history omitted for clarity, described below.]

The result is a multi-turn conversation in which Claude makes several tool requests before giving a final answer. Your application needs to run each requested tool and send the result back automatically, without waiting for further input from the user.
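
To see why the calls must happen in order, here is a minimal sketch of two tools for the date question. The names get_current_datetime and add_duration_to_datetime come from this lesson, and get_current_datetime follows the course's tool functions lesson, but the parameters of add_duration_to_datetime are made up for illustration.

```python
from datetime import datetime, timedelta

DATE_FORMAT = "%Y-%m-%d"  # This sketch exchanges dates as YYYY-MM-DD strings


def get_current_datetime(date_format="%Y-%m-%d %H:%M:%S"):
    if not date_format:
        raise ValueError("date_format cannot be empty")
    return datetime.now().strftime(date_format)


def add_duration_to_datetime(datetime_str, days):
    # Hypothetical signature: needs a starting date as input
    start = datetime.strptime(datetime_str, DATE_FORMAT)
    return (start + timedelta(days=days)).strftime(DATE_FORMAT)


# The second call consumes the output of the first, so it cannot run earlier
today = get_current_datetime(DATE_FORMAT)
print(add_duration_to_datetime(today, 103))
```

Because the second tool's input is the first tool's output, Claude has to see the first result before it can fill in the second request.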

The Multi-Turn Tool Pattern

Here's what happens behind the scenes when Claude needs multiple tools:

  1. User asks: "What day is 103 days from today?"
  2. Claude responds with a tool use block requesting get_current_datetime
  3. Your server calls the function and returns the result in a tool result block
  4. Claude now has the current date but still needs to add 103 days, so it requests add_duration_to_datetime
  5. Your server calls that function and returns the result in another tool result block
  6. Claude now has enough information to provide the final answer

[Figure: the steps above as five messages between your server and Claude, using ToolUse and ToolResult blocks.]
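
The message history after all six steps might look roughly like the sketch below, written as plain dictionaries. The IDs, the dates, the input fields of add_duration_to_datetime, and the wording of the final answer are made-up values for illustration.

```python
messages = [
    # Step 1: the user's question
    {"role": "user", "content": "What day is 103 days from today?"},
    # Step 2: Claude requests the first tool (the ID is a placeholder)
    {"role": "assistant", "content": [
        {"type": "tool_use", "id": "toolu_1",
         "name": "get_current_datetime", "input": {"date_format": "%Y-%m-%d"}},
    ]},
    # Step 3: your server returns the result in a user message (assumed date)
    {"role": "user", "content": [
        {"type": "tool_result", "tool_use_id": "toolu_1", "content": "2025-01-01"},
    ]},
    # Step 4: Claude requests the second tool (hypothetical input fields)
    {"role": "assistant", "content": [
        {"type": "tool_use", "id": "toolu_2", "name": "add_duration_to_datetime",
         "input": {"datetime_str": "2025-01-01", "days": 103}},
    ]},
    # Step 5: your server returns the second result
    {"role": "user", "content": [
        {"type": "tool_result", "tool_use_id": "toolu_2", "content": "2025-04-14"},
    ]},
    # Step 6: Claude answers with text and no tool request
    {"role": "assistant", "content": [
        {"type": "text", "text": "103 days from today is Monday, April 14, 2025."},
    ]},
]

for message in messages:
    print(message["role"])
```

Tool results travel in user messages, and each result's tool_use_id matches the id of the request it answers.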

Building a Conversation Loop

To handle this pattern, you need a conversation loop that continues until Claude stops requesting tools:

python
def run_conversation(messages):
    while True:
        response = chat(messages)

        add_assistant_message(messages, response)

        # Pseudo code
        if response isn't asking for a tool:
            break

        tool_result_blocks = run_tools(response)
        add_user_message(messages, tool_result_blocks)
        
    return messages

[Figure: the loop in the code above. If Claude isn't asking for a tool, we have the final answer; otherwise, run the tool and repeat.]
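
The loop relies on a run_tools helper that this lesson doesn't define. Here is one possible sketch that you can run without an API key: the TOOL_FUNCTIONS table, the tool parameters, the fixed date, and the scripted replies standing in for Claude are all assumptions.

```python
from datetime import date, timedelta
from types import SimpleNamespace as NS

# Hypothetical lookup table from tool name to Python function
TOOL_FUNCTIONS = {
    "get_current_datetime": lambda: "2025-01-01",  # Assumed fixed date
    "add_duration_to_datetime": lambda datetime_str, days: (
        date.fromisoformat(datetime_str) + timedelta(days=days)
    ).isoformat(),
}


def run_tools(response):
    # Build one tool result block for each tool use block in the response
    results = []
    for block in response.content:
        if block.type == "tool_use":
            output = TOOL_FUNCTIONS[block.name](**block.input)
            results.append(
                {"type": "tool_result", "tool_use_id": block.id, "content": output}
            )
    return results


# Scripted stand-ins for Claude's replies; a real app would call the API
scripted_replies = iter([
    NS(stop_reason="tool_use", content=[
        NS(type="tool_use", id="toolu_1", name="get_current_datetime", input={}),
    ]),
    NS(stop_reason="tool_use", content=[
        NS(type="tool_use", id="toolu_2", name="add_duration_to_datetime",
           input={"datetime_str": "2025-01-01", "days": 103}),
    ]),
    NS(stop_reason="end_turn", content=[NS(type="text", text="April 14, 2025")]),
])

messages = [{"role": "user", "content": "What day is 103 days from today?"}]
while True:
    response = next(scripted_replies)  # Replaces the call to chat
    messages.append({"role": "assistant", "content": response.content})
    if response.stop_reason != "tool_use":
        break
    messages.append({"role": "user", "content": run_tools(response)})

print(len(messages))  # 6
```

The helper returns a list because a single response can contain more than one tool use block.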

Refactoring Helper Functions

Before implementing the conversation loop, you need to update your helper functions to handle multiple message blocks properly.

Updating Message Handlers

Your add_user_message and add_assistant_message functions currently assume they're always working with plain text. Update them to handle full message objects:

python
from anthropic.types import Message

def add_user_message(messages, message):
    user_message = {
        "role": "user",
        # Unwrap a full Message; pass strings and block lists through unchanged
        "content": message.content if isinstance(message, Message) else message,
    }
    messages.append(user_message)

def add_assistant_message(messages, message):
    assistant_message = {
        "role": "assistant",
        # Keeping every block preserves tool use requests in the history
        "content": message.content if isinstance(message, Message) else message,
    }
    messages.append(assistant_message)

Both functions now accept a string, a list of blocks, or a complete message object.
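
A minimal sketch of all three input types follows. To keep it runnable without the SDK, it swaps in a hypothetical Message dataclass for anthropic.types.Message and merges the two handlers into one hypothetical add_message helper; the block values are made up.

```python
from dataclasses import dataclass


@dataclass
class Message:
    # Hypothetical stand-in for anthropic.types.Message
    content: list


def add_message(messages, role, message):
    # Hypothetical helper using the same isinstance check as the handlers above
    content = message.content if isinstance(message, Message) else message
    messages.append({"role": role, "content": content})


messages = []

# A plain string is stored as-is
add_message(messages, "user", "What is today's date?")

# A complete message object is unwrapped to its list of blocks
reply = Message(content=[
    {"type": "tool_use", "id": "toolu_1", "name": "get_current_datetime", "input": {}},
])
add_message(messages, "assistant", reply)

# A list of blocks is stored as-is
add_message(messages, "user", [
    {"type": "tool_result", "tool_use_id": "toolu_1", "content": "2025-01-01"},
])

print([type(m["content"]).__name__ for m in messages])  # ['str', 'list', 'list']
```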

Updating the Chat Function

Modify your chat function to accept a list of tools and return the full message instead of just text:

python
def chat(messages, system=None, temperature=1.0, stop_sequences=[], tools=None):
    params = {
        "model": model,
        "max_tokens": 1000,
        "messages": messages,
        "temperature": temperature,
        "stop_sequences": stop_sequences,
    }
    
    if tools:
        params["tools"] = tools
        
    if system:
        params["system"] = system
        
    message = client.messages.create(**params)
    return message
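
Each entry in the tools list pairs a name and description with a JSON Schema for its input. The sketch below shows what such a list might look like; the description and input fields of add_duration_to_datetime, the model name, and the fake client that echoes its arguments are all assumptions for illustration.

```python
from types import SimpleNamespace

# Hypothetical client whose create call returns the arguments it receives
client = SimpleNamespace(messages=SimpleNamespace(create=lambda **params: params))
model = "your-model-name"  # Placeholder, not a real model ID

tools = [
    {
        "name": "get_current_datetime",
        "description": "Returns the current date and time formatted according to the specified format",
        "input_schema": {
            "type": "object",
            "properties": {
                "date_format": {
                    "type": "string",
                    "description": "A string specifying the format of the returned datetime. Uses Python's strftime format codes.",
                },
            },
        },
    },
    {
        "name": "add_duration_to_datetime",
        "description": "Adds a number of days to a date.",
        "input_schema": {  # Hypothetical input fields
            "type": "object",
            "properties": {
                "datetime_str": {"type": "string"},
                "days": {"type": "integer"},
            },
            "required": ["datetime_str", "days"],
        },
    },
]


def chat(messages, tools=None):
    # Trimmed-down chat function that keeps only the tools handling
    params = {"model": model, "max_tokens": 1000, "messages": messages}
    if tools:
        params["tools"] = tools
    return client.messages.create(**params)


question = [{"role": "user", "content": "What day is 103 days from today?"}]
print("tools" in chat(question))               # False
print("tools" in chat(question, tools=tools))  # True
```

Since the tools key is added only when a list is supplied, calls that don't use tools can leave the argument out.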

Extracting Text from Messages

Since the chat function now returns full messages instead of just text, add a helper to extract text when needed:

python
def text_from_message(message):
    # Keep only text blocks, skipping others such as tool use blocks
    return "\n".join(
        block.text for block in message.content if block.type == "text"
    )

This function finds all text blocks in a message and joins them together, which is useful when you need to display the final response to users.
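
As a quick sketch of its behavior, the example below runs the helper on a response that mixes text with a tool request. The SimpleNamespace objects are assumed stand-ins for the SDK's message and block types, and their contents are made up.

```python
from types import SimpleNamespace as NS


def text_from_message(message):
    return "\n".join(
        block.text for block in message.content if block.type == "text"
    )


# Hypothetical response containing one text block and one tool use block
mixed = NS(content=[
    NS(type="text", text="Let me check today's date."),
    NS(type="tool_use", id="toolu_1", name="get_current_datetime", input={}),
])

# Hypothetical response containing only a tool use block
tool_only = NS(content=[
    NS(type="tool_use", id="toolu_2", name="get_current_datetime", input={}),
])

print(text_from_message(mixed))            # Let me check today's date.
print(repr(text_from_message(tool_only)))  # ''
```

A message with no text blocks yields an empty string, so you may want to check for that before displaying anything.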

Why These Changes Matter

These refactoring steps prepare your code for the reality of tool-enabled conversations:

  • Multiple blocks per message - Claude's responses can contain both text and tool use blocks
  • Flexible message handling - Your functions can now work with various message formats
  • Full message preservation - You maintain all the information Claude provides, not just the text portions
  • Tool list support - Your chat function can now receive and use multiple tools

With these foundations in place, you're ready to implement the full conversation loop, which handles multiple tool calls automatically so Claude can use whichever tools it needs to answer a question completely.