Parallelization workflows

Lesson 613 min

When building AI applications, you'll often encounter tasks that look simple but become unwieldy when you try to handle everything in a single request. Let's explore a workflow pattern that breaks such tasks into smaller pieces and gets better results from Claude.

The Problem with Complex Single Requests

Imagine you're building a material designer application where users upload an image of a part and get a recommendation for the best material to make it from. Your first instinct might be to send the image to Claude with a simple prompt asking it to choose among metal, polymer, ceramic, composite, elastomer, and wood.

[Figure: Material Designer page with a dashed area that says to drop an image of your part for an analysis of the best material.]

This basic approach might work, but it asks Claude to do a lot of analysis without telling it what makes each material a good or poor fit. A natural improvement is to expand the prompt with detailed criteria for each material type.

[Figure: User message to Claude, made up of an image block plus a text block of eight metal criteria, then the start of the polymer criteria.]

However, this creates a new problem: the prompt becomes enormous, and Claude has to juggle several complex analyses in a single response. Weighing the pros and cons of every material at once can pull the model's attention away from any one of them.
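
To make the problem concrete, here is a minimal sketch of the single-request approach. The message follows the Messages API shape of an image block plus a text block. The CRITERIA text and the build_single_request helper are hypothetical, and the criteria are much shorter than a real application would need.

```python
import base64

# Hypothetical, abbreviated criteria; a real prompt would list many more per material.
CRITERIA = {
    "metal": "Consider load-bearing strength, corrosion resistance, and machinability.",
    "polymer": "Consider weight, flexibility, and temperature limits.",
    "ceramic": "Consider hardness, heat resistance, and brittleness.",
    "composite": "Consider strength-to-weight ratio and manufacturing cost.",
}


def build_single_request(image_bytes, media_type="image/png"):
    """Hypothetical helper: pack the image and every material's criteria into one message."""
    image_block = {
        "type": "image",
        "source": {
            "type": "base64",
            "media_type": media_type,
            "data": base64.b64encode(image_bytes).decode("ascii"),
        },
    }
    # Every material adds another section to the same prompt.
    sections = [f"{name.title()} criteria: {text}" for name, text in CRITERIA.items()]
    prompt = "Choose the best material for this part.\n\n" + "\n\n".join(sections)
    return {"role": "user", "content": [image_block, {"type": "text", "text": prompt}]}


# Placeholder bytes stand in for a real image file.
message = build_single_request(b"placeholder image bytes")
print(message["content"][1]["text"])
```

Each new material or criterion makes this one prompt longer, and changing the wording for one material means retesting the whole request.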

A Better Approach: Parallelization

Instead of cramming everything into one request, you can split the task into multiple specialized requests that run in parallel. Here's how it works:

[Figure: Four parallel requests to Claude, each a user message with the image plus metal, polymer, ceramic, or composite criteria.]

Send the same image to Claude several times, each time with a different specialized prompt. Each request evaluates the part against just one material type:

  • One request analyzes suitability for metal
  • Another evaluates polymer options
  • A third considers ceramic materials
  • And so on for each material type

Each prompt can be tailored to its material and include only the criteria that matter for it, such as strength requirements, temperature resistance, or manufacturing constraints.
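
One way to send these requests at the same time is a thread pool, sketched here under a few assumptions. The prompts, analyze_in_parallel, and call_claude are hypothetical names, and fake_call_claude is a stand-in that lets the example run without an API key.

```python
from concurrent.futures import ThreadPoolExecutor

# Hypothetical specialized prompts, one per material.
PROMPTS = {
    "metal": "Evaluate this part for metal: strength, corrosion, machinability.",
    "polymer": "Evaluate this part for polymer: weight, flexibility, heat limits.",
    "ceramic": "Evaluate this part for ceramic: hardness, heat resistance, brittleness.",
    "composite": "Evaluate this part for composite: strength-to-weight ratio, cost.",
}


def build_messages(image_block, prompt):
    """Pair the shared image with one material's prompt in a single user message."""
    return [{"role": "user", "content": [image_block, {"type": "text", "text": prompt}]}]


def analyze_in_parallel(image_block, call_claude):
    """Send one request per material concurrently and return {material: analysis}."""
    with ThreadPoolExecutor(max_workers=len(PROMPTS)) as pool:
        # Submit every request first so they are all in flight together.
        futures = {
            material: pool.submit(call_claude, build_messages(image_block, prompt))
            for material, prompt in PROMPTS.items()
        }
        # result() blocks until that request finishes and re-raises any error it hit.
        return {material: future.result() for material, future in futures.items()}


def fake_call_claude(messages):
    """Stand-in for a real API call: echoes the text prompt it received."""
    return "Analysis of: " + messages[0]["content"][1]["text"]


# Placeholder image block; a real one would carry base64-encoded image data.
image = {"type": "image", "source": {"type": "base64", "media_type": "image/png", "data": ""}}
results = analyze_in_parallel(image, fake_call_claude)
for material, analysis in results.items():
    print(material, "->", analysis)
```

In a real application, call_claude could wrap the Anthropic Python SDK's client.messages.create(model=..., max_tokens=..., messages=messages) and return the response text. Threads are a reasonable fit because each request spends most of its time waiting on the network.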

Aggregating the Results

Once all the individual analyses come back, you make one final request that acts as an aggregator. It passes Claude the specialized analyses and asks it to compare them and recommend a material.

[Figure: Metal, polymer, ceramic, and composite analysis results feed into one Claude request that gives the final material recommendation.]

In this final request, Claude doesn't have to evaluate each material from scratch. It only needs to weigh the detailed analyses you've already gathered and identify the most promising option.
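
The aggregation step might look like this minimal sketch, assuming the analyses arrive as a dictionary of material name to text. The prompt wording, the tag name, the sample analyses, and the call_claude parameter are all hypothetical, and a stand-in function replaces the real API call.

```python
def build_aggregation_prompt(analyses):
    """Hypothetical helper: label each analysis so Claude can tell them apart."""
    blocks = "\n".join(
        f'<result material="{material}">\n{text}\n</result>'
        for material, text in analyses.items()
    )
    return (
        "Here are separate evaluations of the same part, one per material.\n"
        f"{blocks}\n"
        "Compare them and recommend the single best material, with a short justification."
    )


def aggregate(analyses, call_claude):
    """Make the final request and return whatever call_claude returns."""
    messages = [{"role": "user", "content": build_aggregation_prompt(analyses)}]
    return call_claude(messages)


def fake_call_claude(messages):
    """Stand-in for a real API call: reports how many analyses it was given."""
    count = messages[0]["content"].count("<result ")
    return f"Compared {count} analyses"


# Made-up analyses for illustration only.
analyses = {
    "metal": "Strong enough for the load, but heavy.",
    "polymer": "Light and inexpensive, but may deform under heat.",
}
print(aggregate(analyses, fake_call_claude))  # prints "Compared 2 analyses"
```

Wrapping each analysis in its own labeled tag keeps the boundaries between results clear, so a point made about one material is less likely to be attributed to another.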

The Parallelization Pattern

This approach follows a general pattern called a parallelization workflow:

[Figure: Parallelization workflow diagram in which a user task splits into three parallelizable sub-tasks that feed an aggregator.]

  1. Split a single complex task into multiple specialized sub-tasks
  2. Run the sub-tasks in parallel (simultaneously)
  3. Aggregate the results together in a final step

The key insight is that the parallel sub-tasks don't need to be identical. Each can use its own prompt, tools, or approach, tailored to its purpose.
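
The split, run, and aggregate steps can be written once as a generic function. This sketch uses asyncio and assumes each sub-task is an async function that takes the task and returns text. All names are hypothetical, and the two sub-tasks are stand-ins chosen to show that they can do different kinds of work.

```python
import asyncio


async def run_workflow(task, subtasks, aggregate):
    """Run every sub-task concurrently on the same task, then aggregate the results."""
    # Step 2: gather() runs the coroutines concurrently and returns results in input order.
    outputs = await asyncio.gather(*(fn(task) for fn in subtasks.values()))
    # Step 3: hand the named results to the aggregator.
    return await aggregate(dict(zip(subtasks, outputs)))


async def strength_review(task):
    """Stand-in for a Claude request with a specialized prompt."""
    await asyncio.sleep(0.01)  # simulates waiting on the network
    return f"strength review of {task}"


async def cost_lookup(task):
    """Stand-in for a sub-task that calls a tool instead."""
    await asyncio.sleep(0.01)
    return f"cost estimate for {task}"


async def join_results(results):
    """Stand-in aggregator: joins the results instead of asking Claude to compare them."""
    return "; ".join(f"{name}: {text}" for name, text in results.items())


# Step 1: the split is expressed as a mapping of sub-task names to functions.
SUBTASKS = {"strength": strength_review, "cost": cost_lookup}

print(asyncio.run(run_workflow("bracket", SUBTASKS, join_results)))
# prints "strength: strength review of bracket; cost: cost estimate for bracket"
```

Because run_workflow only relies on each sub-task accepting the task and returning a result, adding another sub-task is one more entry in the mapping.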

Benefits of Parallelization

This workflow pattern offers several advantages:

  • Focused attention: Each request lets Claude concentrate on one specific analysis instead of juggling several complex considerations
  • Easier optimization: You can improve and test the prompt for each sub-task independently
  • Better scalability: Adding new material types or criteria doesn't complicate existing sub-tasks
  • Faster execution: Because the sub-tasks run at the same time, they usually finish sooner than if you ran the same sub-tasks one after another
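
A rough timing model shows where the speedup comes from. It assumes n sub-tasks with durations t_1 through t_n, an aggregation step that takes t_agg, and no overhead or rate limiting; the symbols and the example durations are illustrative assumptions, not measurements.

```latex
% Sequential: wait for every sub-task in turn, then aggregate.
T_{\text{seq}} = \sum_{i=1}^{n} t_i + t_{\text{agg}}

% Parallel: wait only for the slowest sub-task, then aggregate.
T_{\text{par}} = \max_{1 \le i \le n} t_i + t_{\text{agg}}

% Hypothetical example: t = (4, 5, 6, 5) seconds and t_agg = 3 seconds.
T_{\text{seq}} = (4 + 5 + 6 + 5) + 3 = 23 \text{ s}, \qquad
T_{\text{par}} = 6 + 3 = 9 \text{ s}
```

Under these assumptions, the slowest sub-task sets the pace, so adding another sub-task only increases the total time if it becomes the slowest one.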

When to Use This Pattern

Parallelization works well when a complex task breaks down into independent sub-problems, meaning no sub-task needs another's output before it can start. Look for situations where you're asking Claude to consider multiple options, perform several types of analysis, or handle different aspects of the same problem at once.
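
One simple way to check for independence is to write down which results each step needs before it can start. This sketch uses the standard library's graphlib module (Python 3.9 or later) to group steps into stages that could run together; the parallel_stages helper and the step names are hypothetical.

```python
from graphlib import TopologicalSorter


def parallel_stages(dependencies):
    """Hypothetical helper: group steps into stages whose members can run concurrently."""
    sorter = TopologicalSorter(dependencies)
    sorter.prepare()
    stages = []
    while sorter.is_active():
        # get_ready() returns every step whose prerequisites are already done.
        ready = sorter.get_ready()
        stages.append(sorted(ready))
        sorter.done(*ready)
    return stages


# Each step maps to the set of steps whose output it needs.
material_task = {
    "metal": set(),
    "polymer": set(),
    "ceramic": set(),
    "composite": set(),
    "aggregate": {"metal", "polymer", "ceramic", "composite"},
}
print(parallel_stages(material_task))
# prints [['ceramic', 'composite', 'metal', 'polymer'], ['aggregate']]
```

A wide first stage followed by a single final step is the shape this pattern fits. If every stage holds only one step, the task is sequential and there is nothing to run in parallel.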

The pattern is especially useful when each sub-task benefits from its own specialized prompt, or when you want every option covered thoroughly without overloading a single request.