We're going to build a practical project that lets Claude set reminders for future dates. This sounds simple at first, but it exposes several gaps in what Claude can do on its own, and we'll fill those gaps with custom tools.

[Figure: In a chat, a user asks for a reminder for a doctor's appointment a week from Thursday, a goal that takes 3 to 4 custom tools.]

The goal is a conversation like this: you tell Claude "Set a reminder for my doctor's appointment. It's a week from Thursday," and Claude responds "OK, I will remind you." To make this work, we first need to understand why it's harder than it looks.

Why This Is Challenging

Claude has some built-in knowledge about dates and times, but it also has some significant limitations:

  • Claude might know the current date, but not the exact time
  • Claude doesn't always handle date and time arithmetic well, especially when looking many days into the future
  • Claude doesn't know how to set a reminder!

[Figure: The three limitations above, beside a chat mockup of the reminder request and the reply "OK, I will remind you."]

Because of these limitations, even a simple request like "set a reminder for 24 hours from now" breaks down. Claude can't turn "24 hours from now" into a specific moment without knowing the current time. And even if it could calculate the right date and time, it has no mechanism for creating the reminder.
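
To see why the date alone isn't enough, here is a small sketch in Python. The two timestamps are made-up values for illustration: both fall on the same date, yet "24 hours from now" lands at very different moments depending on which one is "now."

```python
from datetime import datetime, timedelta

# Hypothetical values for "now": same calendar date, different times of day.
morning = datetime(2025, 3, 4, 8, 0)
late_night = datetime(2025, 3, 4, 23, 30)

# Compute "24 hours from now" for each candidate.
morning_target = morning + timedelta(hours=24)
late_night_target = late_night + timedelta(hours=24)

print(morning_target)     # 2025-03-05 08:00:00
print(late_night_target)  # 2025-03-05 23:30:00

# How far apart the two reminders would fire.
gap = late_night_target - morning_target
print(gap)                # 15:30:00
```

A reminder based on a guessed time of day could fire many hours early or late.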

Tools We Need

To solve these problems, we'll create three custom tools that work together:

[Figure: The three tools to build: get the current date time, add duration to date time, and set a reminder, each described below.]

Get the Current Date Time

This is our starting tool. It gives Claude both the current date and the exact time, so Claude knows when "now" actually is.
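
A minimal sketch of such a tool might look like the following. The function name get_current_datetime, the date_format parameter, and its default value are the ones this course uses when it builds the tool. The accompanying dictionary follows the name, description, and input_schema shape that Anthropic's Messages API uses for tool definitions, though the wording inside it is our own.

```python
from datetime import datetime


def get_current_datetime(date_format: str = "%Y-%m-%d %H:%M:%S") -> str:
    """Return the machine's current local date and time as a string."""
    if not date_format:
        # A clear error message gives Claude something it can act on.
        raise ValueError("date_format cannot be empty")
    return datetime.now().strftime(date_format)


# Tool definition that describes the function to Claude.
get_current_datetime_schema = {
    "name": "get_current_datetime",
    "description": "Returns the current local date and time as a formatted string.",
    "input_schema": {
        "type": "object",
        "properties": {
            "date_format": {
                "type": "string",
                "description": "A Python strftime format string.",
            }
        },
        "required": [],  # date_format is optional
    },
}

print(get_current_datetime())         # full timestamp
print(get_current_datetime("%H:%M"))  # hours and minutes only
```

This sketch uses the local time of the machine running the code, which may differ from the user's time zone.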

Add Duration to Date Time

This tool handles the math of adding time periods to dates. Instead of relying on Claude to work out "what date is 379 days from January 13th, 1973," we give it a tool that computes the answer in code.
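
One way to sketch this tool is to hand the arithmetic to Python's timedelta. The name add_duration_to_datetime, its parameters, the ISO 8601 string format, and the list of supported units are all assumptions for illustration.

```python
from datetime import datetime, timedelta

# Assumed set of units; each one is a valid timedelta keyword argument.
SUPPORTED_UNITS = ("seconds", "minutes", "hours", "days", "weeks")


def add_duration_to_datetime(start: str, duration: float, unit: str = "days") -> str:
    """Add a duration to an ISO 8601 date or datetime string (hypothetical tool)."""
    if unit not in SUPPORTED_UNITS:
        raise ValueError(f"unit must be one of {SUPPORTED_UNITS}")
    # A date-only string such as "1973-01-13" is parsed as midnight.
    start_dt = datetime.fromisoformat(start)
    # Builds, for example, timedelta(days=379).
    return (start_dt + timedelta(**{unit: duration})).isoformat()


print(add_duration_to_datetime("1973-01-13", 379))  # 1974-01-27T00:00:00
```

The result checks out by hand: 1973 is not a leap year, so 365 days reach January 13th, 1974, and the remaining 14 days reach January 27th. Months and years are left out here because timedelta has no such units; their lengths vary.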

Set a Reminder

Finally, Claude needs a way to actually create reminders. This tool supplies the missing mechanism for scheduling a future notification.
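
As a rough sketch, a reminder tool only needs to record what to remind the user about and when. The names set_reminder and due_reminders and the in-memory list below are hypothetical stand-ins; a real application would likely use a database or a scheduling service instead.

```python
from datetime import datetime

# Hypothetical storage: an in-memory list that is lost when the program exits.
reminders: list[dict] = []


def set_reminder(content: str, timestamp: str) -> str:
    """Store a reminder and return a confirmation string (hypothetical tool)."""
    when = datetime.fromisoformat(timestamp)  # raises ValueError on malformed input
    reminders.append({"content": content, "when": when})
    return f"Reminder set for {when.isoformat()}: {content}"


def due_reminders(now: datetime) -> list[str]:
    """Return the text of every reminder whose time has arrived (hypothetical helper)."""
    return [r["content"] for r in reminders if r["when"] <= now]


# Example values are made up for illustration.
print(set_reminder("Doctor's appointment", "2025-03-13T09:00:00"))
# Reminder set for 2025-03-13T09:00:00: Doctor's appointment
```

Returning a confirmation string gives Claude something concrete to check before it replies "OK, I will remind you."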

We'll implement these tools one at a time, starting with the datetime tool to learn how tool calling works, then moving on to the other two. By the end, Claude will be able to take natural language reminder requests and turn them into scheduled notifications.
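
As a preview of how the three tools could chain together for "a week from Thursday," the sketch below hard-codes a plausible sequence of calls instead of asking Claude to choose them. The tool names, the fixed clock, and the reading of the phrase as "the upcoming Thursday plus seven days" are all assumptions for illustration.

```python
from datetime import datetime, timedelta

saved = []  # hypothetical reminder store


def get_current_datetime():
    # Fixed clock (a Tuesday) so the example is repeatable.
    return "2025-03-04T09:00:00"


def add_duration_to_datetime(start, days):
    return (datetime.fromisoformat(start) + timedelta(days=days)).isoformat()


def set_reminder(content, timestamp):
    saved.append((content, timestamp))
    return f"Reminder set for {timestamp}"


# Map each hypothetical tool name to the function that runs it.
TOOLS = {
    "get_current_datetime": get_current_datetime,
    "add_duration_to_datetime": add_duration_to_datetime,
    "set_reminder": set_reminder,
}


def run_tool(name, tool_input):
    """Look up a tool by name and call it with keyword arguments."""
    return TOOLS[name](**tool_input)


# Step 1: find out when "now" is.
now = run_tool("get_current_datetime", {})

# Step 2: days until Thursday (weekday 3; 0 if today is Thursday), plus one week.
days_ahead = (3 - datetime.fromisoformat(now).weekday()) % 7 + 7
target = run_tool("add_duration_to_datetime", {"start": now, "days": days_ahead})

# Step 3: create the reminder.
result = run_tool("set_reminder", {"content": "Doctor's appointment", "timestamp": target})
print(result)  # Reminder set for 2025-03-13T09:00:00
```

Each step depends on the output of the one before it, which is why a single request can take several tool calls.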