We're going to build a CLI-based chatbot that demonstrates how Model Context Protocol (MCP) clients and servers work together. This hands-on project will give you practical experience with both sides of the MCP architecture.

What We're Building

Our chatbot will allow users to interact with a collection of documents through natural language. The system consists of two main components:

  • An MCP client that handles user interactions and communicates with Claude
  • An MCP server that provides tools for reading and updating documents

[Figure: Our server hosts the MCP client, which communicates in both directions with the MCP server. The MCP server's tools read and update four documents.]
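To get a feel for that two-way link, here is a minimal sketch of one round trip. MCP messages use JSON-RPC 2.0, and a client invokes a tool with the tools/call method. The function names are hypothetical, and a direct function call stands in for the real transport and initialization handshake.

```python
import json


def server_handle(raw_request: str) -> str:
    """Hypothetical MCP server side: decode a request, encode a response."""
    request = json.loads(raw_request)
    params = request["params"]
    # Placeholder result: a real server would run the named tool here.
    text = f"called {params['name']} on {params['arguments']['doc_id']}"
    response = {
        "jsonrpc": "2.0",
        "id": request["id"],  # echo the id so the client can match the reply
        "result": {"content": [{"type": "text", "text": text}]},
    }
    return json.dumps(response)


def client_call_tool(request_id: int, name: str, arguments: dict) -> str:
    """Hypothetical MCP client side: send tools/call, return the text result."""
    request = {
        "jsonrpc": "2.0",
        "id": request_id,
        "method": "tools/call",
        "params": {"name": name, "arguments": arguments},
    }
    # Assumption: a function call replaces the real transport.
    reply = json.loads(server_handle(json.dumps(request)))
    return reply["result"]["content"][0]["text"]


print(client_call_tool(1, "read_doc_contents", {"doc_id": "report.txt"}))
# prints: called read_doc_contents on report.txt
```

The two sides share nothing but serialized messages, which is why a client and a server can be written by different developers.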

The MCP server will expose two tools to Claude:

  • A tool to read a document's contents
  • A tool to update a document's contents

For simplicity, all documents are stored in memory. They include document.pdf, spreadsheet.xlsx, report.txt, and spec.md.
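Here is a rough sketch of the logic behind those two tools, assuming the in-memory store is a dictionary that maps file names to text. The function names, the placeholder contents, and the find-and-replace style of update are hypothetical choices; the project's own tools may look different.

```python
# Assumption: each document is plain text keyed by its file name.
# The contents are placeholders, not the project's real data.
docs = {
    "document.pdf": "Placeholder PDF text.",
    "spreadsheet.xlsx": "Placeholder spreadsheet text.",
    "report.txt": "Status: draft",
    "spec.md": "Placeholder spec text.",
}


def read_document(doc_id: str) -> str:
    """Hypothetical read tool: return a document's contents."""
    if doc_id not in docs:
        raise ValueError(f"Unknown document: {doc_id}")
    return docs[doc_id]


def update_document(doc_id: str, old_text: str, new_text: str) -> None:
    """Hypothetical update tool: replace every occurrence of old_text."""
    # Reusing read_document gives the same error for unknown names.
    docs[doc_id] = read_document(doc_id).replace(old_text, new_text)


update_document("report.txt", "draft", "final")
print(read_document("report.txt"))  # prints: Status: final
```

Because the documents live only in memory, any updates are lost when the process exits.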

Important Architecture Note

In real-world projects, you typically implement either an MCP client or an MCP server, not both. You might build:

  • Just an MCP server to expose your service's capabilities to AI models
  • Just an MCP client to connect to existing MCP servers built by other developers

[Figure: Our server contains the MCP client, which connects both ways to a separate MCP server.]

We're building both components in this project purely for learning purposes, so you can see how they communicate and work together.

Project Setup

Download cli_project.zip from the Downloads section at the end of this lesson and extract it to your preferred development directory. Open your code editor in the project folder.
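Any unzip tool will do, but if you prefer to script this step, a small sketch using Python's standard zipfile module is enough. The extract_project helper and the example destination folder are hypothetical, not part of the project.

```python
import zipfile
from pathlib import Path


def extract_project(zip_path: Path, dest_dir: Path) -> list:
    """Hypothetical helper: unpack the archive and return its entry names."""
    dest_dir.mkdir(parents=True, exist_ok=True)  # create the folder if needed
    with zipfile.ZipFile(zip_path) as archive:
        archive.extractall(dest_dir)
        return archive.namelist()


# Example call (the "projects" folder is a hypothetical destination):
# extract_project(Path("cli_project.zip"), Path.home() / "projects")
```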

Configuration

The project includes a README.md file with detailed setup instructions. You'll need to:

  1. Add your Anthropic API key to the .env file
  2. Install dependencies using either uv (recommended) or pip

[Figure: The project README.md, with Step 1 to set ANTHROPIC_API_KEY in the .env file and Step 2 to install dependencies.]

The .env file should contain the following line, with the placeholder replaced by your own key:

```bash
ANTHROPIC_API_KEY="your-api-key-here"
```
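It is easy to leave the placeholder in place by accident. Here is a minimal check, assuming the file uses simple NAME="value" lines. The helper names are hypothetical.

```python
from typing import Optional

PLACEHOLDER = "your-api-key-here"


def read_api_key(env_text: str) -> Optional[str]:
    """Hypothetical helper: return ANTHROPIC_API_KEY from .env text, or None."""
    for line in env_text.splitlines():
        # Assumption: one NAME=value pair per line, optionally double-quoted.
        name, sep, value = line.partition("=")
        if sep and name.strip() == "ANTHROPIC_API_KEY":
            return value.strip().strip('"')
    return None


def key_is_configured(env_text: str) -> bool:
    """True if a non-empty key other than the placeholder is present."""
    key = read_api_key(env_text)
    return bool(key) and key != PLACEHOLDER


print(key_is_configured('ANTHROPIC_API_KEY="your-api-key-here"'))  # prints: False
```

To check your own setup, pass in the text of your .env file. This only confirms that a value is present, not that the key is valid.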

Running the Project

Once setup is complete, navigate to your project directory in the terminal and run:

```bash
# If using uv (recommended)
uv run main.py

# If using standard Python
python main.py
```
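If you are not sure which of the two commands applies to your machine, this small sketch picks one based on whether uv is on your PATH. The launch_command helper is hypothetical, and it assumes you run it from the project directory with dependencies already installed.

```python
import shutil
import sys


def launch_command(has_uv: bool) -> list:
    """Hypothetical helper: choose the command that starts the chatbot."""
    if has_uv:
        return ["uv", "run", "main.py"]
    # Fall back to the Python interpreter running this script.
    return [sys.executable, "main.py"]


# shutil.which returns None when the executable is not on PATH.
command = launch_command(shutil.which("uv") is not None)
print(" ".join(command))
```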

You should see a chat prompt appear. Test it by asking a simple question like "what's 1+1?" to verify everything is working correctly.
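Behind a prompt like this, each turn typically appends your message to a history, sends the history to the model, and records the reply. The sketch here shows that pattern under stated assumptions: chat_turn and fake_model are hypothetical, and fake_model is a stub that never contacts Claude, so the starter project's code may be organized differently.

```python
from typing import Callable, Dict, List

Message = Dict[str, str]


def chat_turn(
    history: List[Message],
    user_text: str,
    ask_model: Callable[[List[Message]], str],
) -> str:
    """Hypothetical single turn: record the question, then the answer."""
    history.append({"role": "user", "content": user_text})
    reply = ask_model(history)  # the model sees the whole conversation so far
    history.append({"role": "assistant", "content": reply})
    return reply


def fake_model(messages: List[Message]) -> str:
    """Stub standing in for a call to Claude (assumption for illustration)."""
    return f"received {len(messages)} message(s)"


history: List[Message] = []
print(chat_turn(history, "what's 1+1?", fake_model))
# prints: received 1 message(s)
```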

The starter project already includes basic chat functionality with Claude. In the following videos, we'll add MCP server capabilities and document management features to create a fully functional document-aware chatbot.

Downloads

  • Starter project (cli_project.zip)

    The chatbot project you build on for the rest of this section.

  • Completed project (cli_project_COMPLETE.zip)

    The finished version, for checking your work.
