Prompt caching speeds up Claude's responses and reduces the cost of text generation by reusing computational work from previous requests. Instead of throwing away its processing work after each request, Claude can save that work and reuse it when you send the same content again.

How Claude Normally Processes Requests

To understand prompt caching, let's first look at what happens during a typical request without caching enabled.

[Figure: A typical request. Our server sends Claude one user message, "Summarize this long text:" plus a text placeholder.]

When you send a message to Claude, it doesn't immediately start generating a response. It works through four steps, and the first three are preprocessing work on your input:

[Figure: The first three of Claude's four steps are marked as work done on the input message only, before it returns a summary.]

  • Tokenizes the prompt (breaks text into smaller units)
  • Creates embeddings for each token (mathematical representations)
  • Adds context based on surrounding text
  • Only then generates the actual output text

[Figure: The four processing steps selected inside the Claude box, ready to be dragged into an empty dashed box labeled "Trash".]

After sending you the response, Claude discards all this computational work and starts the next request from scratch.
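A toy sketch can make this flow concrete. Everything in it is a hypothetical stand-in rather than Claude's internals: a whitespace split plays the tokenizer, a hash plays the embedding, and a running mean plays the context step. The point is only the order of the four steps and the fact that nothing survives the call.

```python
import hashlib


def tokenize(text: str) -> list[str]:
    """Step 1 (toy stand-in): split text into units on whitespace."""
    return text.split()


def embed(tokens: list[str]) -> list[float]:
    """Step 2 (toy stand-in): map each token to one number in [0, 1]."""
    return [hashlib.sha256(t.encode()).digest()[0] / 255 for t in tokens]


def add_context(embeddings: list[float]) -> list[float]:
    """Step 3 (toy stand-in): blend each value with all values before it."""
    total, context = 0.0, []
    for count, value in enumerate(embeddings, start=1):
        total += value
        context.append(total / count)
    return context


def generate(context: list[float]) -> str:
    """Step 4 (toy stand-in): produce output text from the processed input."""
    return f"summary of {len(context)} tokens"


def handle_request(prompt: str) -> str:
    # The preprocessing result lives only in a local variable,
    # so it is discarded as soon as the function returns.
    context = add_context(embed(tokenize(prompt)))
    return generate(context)


print(handle_request("Summarize this long text: hello world"))
# prints "summary of 6 tokens"
```

Calling handle_request twice with the same prompt runs all four steps twice.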

The Problem with Repeated Content

Here's where things get inefficient. Imagine you're having a conversation with Claude, so your follow-up request includes:

[Figure: Follow-up request with the same "Summarize this long text" message, Claude's summary, then "The summary needs more focus on".]

  • The same original user message from before
  • Claude's previous response
  • Your new follow-up message

[Figure: In the follow-up request, Claude points back to the repeated first user message, "Summarize this long text", that it just processed.]

Claude has to reprocess that original message all over again, even though it just analyzed the exact same content moments earlier. As Claude might think: "I just processed that message and threw away all the work I did. I could have reused it!"
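To get a rough sense of how much work is repeated, here is a small sketch that counts input tokens per request. It assumes one word equals one token (real tokenizers differ), and the message lengths, the follow-up text, and the function names are all hypothetical.

```python
def count_tokens(text: str) -> int:
    """Assumption: one whitespace-separated word counts as one token."""
    return len(text.split())


def input_per_request(turns: list[tuple[str, str]]) -> list[dict[str, int]]:
    """For each user turn, report total input and how much was sent before."""
    history = 0     # tokens in the conversation so far
    last_input = 0  # tokens in the previous request's input
    rows = []
    for role, text in turns:
        history += count_tokens(text)
        if role == "user":
            # Each request resends the full history, including the last input.
            rows.append({"total": history, "repeated": last_input})
            last_input = history
    return rows


# Hypothetical conversation: a long document, a summary, a short follow-up.
conversation = [
    ("user", "Summarize this long text: " + "word " * 1000),
    ("assistant", "word " * 100),
    ("user", "Make it shorter"),
]

for row in input_per_request(conversation):
    print(row)
# {'total': 1004, 'repeated': 0}
# {'total': 1107, 'repeated': 1004}
```

With these made-up lengths, 1,004 of the follow-up's 1,107 input tokens were already processed as input in the first request.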

How Prompt Caching Solves This

Prompt caching changes this wasteful process. Instead of discarding the preprocessing work, Claude saves it in a cache.

[Figure: An initial request passing through Claude's four steps to a summary reply, next to an empty Trash box and an empty Cache box.]

Here's how it works:

  1. Initial request: Claude processes your message and writes the computational work to a cache
  2. Follow-up requests: When Claude sees the same content again, it reads the previously processed work from the cache instead of starting over
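As a sketch of what these two requests might look like against the Anthropic Messages API, the code below builds both request bodies without sending them. It assumes you mark the reusable content with a cache_control field of type "ephemeral" on a content block; check the current API documentation for details such as the minimum cacheable length. The model name, the document text, and the helper functions are hypothetical placeholders.

```python
MODEL = "YOUR_MODEL_NAME"          # hypothetical placeholder
LONG_TEXT = "your long text here"  # hypothetical placeholder


def first_message() -> dict:
    """The user message we want cached, built identically every time."""
    return {
        "role": "user",
        "content": [
            {
                "type": "text",
                "text": f"Summarize this long text: {LONG_TEXT}",
                # Assumption: marks the prompt up to this block as cacheable.
                "cache_control": {"type": "ephemeral"},
            }
        ],
    }


def build_request(messages: list[dict]) -> dict:
    """Hypothetical helper that wraps messages in a request body."""
    return {"model": MODEL, "max_tokens": 1024, "messages": messages}


# 1. Initial request: expected to write the marked content to the cache.
initial = build_request([first_message()])

# 2. Follow-up request: starts with the same message, so it can read the cache.
follow_up = build_request([
    first_message(),
    {"role": "assistant", "content": "Claude's previous summary"},
    {"role": "user", "content": "Make it shorter"},
])

print(initial["messages"][0] == follow_up["messages"][0])  # prints True
```

When you send requests like these, the cache_creation_input_tokens and cache_read_input_tokens fields in the response's usage data should tell you whether a write or a read took place.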

[Figure: A cache table pairing a user message that asks to summarize a long text with the saved tokenizing, embedding, and context work.]

The cache acts like a lookup table: "If I ever see this message again, I'll reuse this work I already did."
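A minimal sketch of that lookup table, assuming the key is the sequence of messages from the start of the prompt and that the longest previously seen prefix is reused. The preprocess and process functions are hypothetical stand-ins, not Claude's actual implementation.

```python
# Maps a prefix of messages to the work already done on it.
cache: dict[tuple[str, ...], list[str]] = {}


def preprocess(message: str) -> list[str]:
    """Hypothetical stand-in for tokenizing, embedding, and adding context."""
    return message.split()


def process(messages: list[str]) -> tuple[list[str], int]:
    """Return the processed work and how many messages came from the cache."""
    reused, work = 0, []
    # Cache read: look for the longest prefix we have already processed.
    for n in range(len(messages), 0, -1):
        prefix = tuple(messages[:n])
        if prefix in cache:
            reused, work = n, list(cache[prefix])
            break
    # Only the messages after the cached prefix need fresh processing.
    for message in messages[reused:]:
        work.extend(preprocess(message))
    # Cache write: save the result for later requests.
    cache[tuple(messages)] = list(work)
    return work, reused


_, first_reused = process(["Summarize this long text"])
_, second_reused = process(
    ["Summarize this long text", "Here is a summary", "Make it shorter"]
)
print(first_reused, second_reused)  # prints "0 1"
```

The sketch keys on a prefix rather than on individual messages because the context step depends on the text that came before, so saved work is only valid when everything ahead of it is unchanged.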

Key Benefits and Limitations

[Figure: Claude writes the work done on the prompt "Please summarize this" to the cache, then reads it on the follow-up request.]

Prompt caching offers several advantages:

  • Faster responses: Requests that reuse cached content skip that preprocessing, so they complete more quickly
  • Lower costs: Input read from the cache costs less than input processed from scratch
  • Automatic reuse: Once you enable caching, the initial request writes to the cache and follow-up requests read from it
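The cost benefit can be estimated with a little arithmetic. A 5-minute cache write costs 1.25 times the normal input price and a cache read costs 0.1 times at the standard rate; some models read at a lower rate, such as 0.05 times on Claude Opus 5.6 and Claude Sonnet 5.6 and 0.025 times on Claude Fable 5.2. This sketch uses the standard rate. The token counts are hypothetical, costs are in units of one normal input token, and every follow-up is assumed to hit the cache.

```python
WRITE_MULTIPLIER = 1.25  # 5-minute cache write
READ_MULTIPLIER = 0.1    # standard cache read rate


def cost_without_cache(shared: int, new: int, requests: int) -> float:
    """Every request pays full price for the shared and new tokens."""
    return requests * (shared + new)


def cost_with_cache(shared: int, new: int, requests: int) -> float:
    """One cache write, then cache reads; new tokens stay at full price."""
    write = WRITE_MULTIPLIER * shared
    reads = (requests - 1) * READ_MULTIPLIER * shared
    return write + reads + requests * new


# Hypothetical workload: a 10,000-token document plus 200 new tokens each time.
for n in (1, 5):
    plain = cost_without_cache(10_000, 200, n)
    cached = cost_with_cache(10_000, 200, n)
    print(f"{n} request(s): {plain:.0f} uncached vs {cached:.0f} cached")
# 1 request(s): 10200 uncached vs 12700 cached
# 5 request(s): 51000 uncached vs 17500 cached
```

With these multipliers a single request costs slightly more with caching, and the savings only appear once the content is reused.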

However, there are important limitations to keep in mind:

  • Short lifespan: By default, a cache entry only lives for 5 minutes after it was last used
  • Exact matches required: Caching only helps when you repeatedly send identical content

The exact-match requirement is less restrictive than it sounds, because repeated content is very common in conversational applications and document analysis workflows.
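The lifespan and exact-match limits can be sketched together. This toy assumes the 5-minute timer resets each time an entry is used, and it takes the current time as an argument so the behavior is easy to follow. The ExpiringCache class is hypothetical.

```python
class ExpiringCache:
    """Hypothetical cache with exact-match keys and a sliding lifespan."""

    def __init__(self, ttl_seconds: float = 5 * 60) -> None:
        self.ttl_seconds = ttl_seconds
        self._last_used: dict[str, float] = {}

    def lookup(self, content: str, now: float) -> bool:
        """Return True on a cache hit and False on a miss."""
        last = self._last_used.get(content)
        hit = last is not None and now - last < self.ttl_seconds
        # A miss writes a new entry; a hit resets the timer (assumption).
        self._last_used[content] = now
        return hit


cache = ExpiringCache()
results = [
    cache.lookup("Please summarize this", now=0),    # first time seen
    cache.lookup("Please summarize this", now=240),  # 240 s since last use
    cache.lookup("Please summarize this", now=500),  # 260 s since last use
    cache.lookup("Please summarize this", now=900),  # 400 s, entry expired
    cache.lookup("please summarize this", now=910),  # one character differs
]
print(results)  # prints [False, True, True, False, False]
```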

Prompt caching is particularly valuable when users frequently reference the same documents, continue conversations, or iterate on prompts that share the same opening content within a short timeframe.