Prompt caching in action

Lesson 48, 8 min

Prompt caching is an optimization feature that makes requests cheaper and faster when you repeatedly send the same content to Claude. The initial request writes to the cache, and follow-up requests can read from it. By default, a cache entry lives for 5 minutes, and the timer restarts each time the entry is read. This is useful because many applications send identical tool schemas, system prompts, or message histories on request after request.

Claude writes the work done on the prompt "Please summarize this" to the cache, then reads it on the follow-up request.
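To make the timing concrete, here is a minimal sketch of the write, read, and expire cycle. ToyCache and its request method are hypothetical names for a toy model, not Anthropic's implementation. It assumes a 5-minute lifetime that restarts on every use, and it ignores the minimum length a real prompt needs before it can be cached.

```python
TTL_SECONDS = 5 * 60  # 5-minute cache lifetime


class ToyCache:
    """Hypothetical model of cache timing, not the real service."""

    def __init__(self):
        self._last_used = {}  # prompt -> time (seconds) of last write or read

    def request(self, prompt, now):
        last = self._last_used.get(prompt)
        hit = last is not None and now - last < TTL_SECONDS
        self._last_used[prompt] = now  # assumption: any use restarts the timer
        return "read" if hit else "write"


cache = ToyCache()
prompt = "Please summarize this"
events = [cache.request(prompt, t) for t in (0, 60, 330, 700)]
print(events)  # ['write', 'read', 'read', 'write']
```

The request at 330 seconds still hits because the read at 60 seconds restarted the timer. The request at 700 seconds arrives after a 370-second gap, so it has to write again.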

How Prompt Caching Works

When you mark content for caching, Claude processes it once and stores the result. Subsequent requests that begin with the exact same content can skip that processing and read directly from the cache. This only works if the content is identical: changing even a single character causes a cache miss.
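One way to picture the exact-match rule is a lookup table keyed by a hash of the content. The sketch below is only a mental model: the SHA-256 key, the process function, and the sample strings are all assumptions for illustration.

```python
import hashlib

store = {}  # hash of content -> stored result


def process(content):
    """Hypothetical helper: return (result, 'read' or 'write')."""
    key = hashlib.sha256(content.encode("utf-8")).hexdigest()
    if key in store:
        return store[key], "read"  # identical content: skip the work
    store[key] = content.split()  # stand-in for the expensive processing
    return store[key], "write"


original = "You are a helpful assistant."
edited = "You are a helpful assistant!"  # only the last character differs

statuses = [process(text)[1] for text in (original, original, edited)]
print(statuses)  # ['write', 'read', 'write']
```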

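You can set up to four cache breakpoints in a single request. Each breakpoint caches everything from the start of the request up to and including the marked block, and the request is read in this order: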

  • Tool schemas
  • System prompt
  • Message history
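As a rough sketch, a request with one breakpoint in each of these three places might look like the following. The get_time tool, the prompt text, and the count_breakpoints helper are hypothetical, and required fields such as model and max_tokens are left out. Content this short would also fall below the minimum cacheable length in a real request.

```python
params = {
    # 1. Tool schemas: breakpoint on the last tool (hypothetical tool)
    "tools": [{
        "name": "get_time",
        "description": "Returns the current time.",
        "input_schema": {"type": "object", "properties": {}},
        "cache_control": {"type": "ephemeral"},
    }],
    # 2. System prompt: covers the tools plus this block
    "system": [{
        "type": "text",
        "text": "You are a helpful assistant.",
        "cache_control": {"type": "ephemeral"},
    }],
    # 3. Message history: covers tools, system, and messages up to here
    "messages": [{
        "role": "user",
        "content": [{
            "type": "text",
            "text": "Please summarize this",
            "cache_control": {"type": "ephemeral"},
        }],
    }],
}


def count_breakpoints(request):
    """Hypothetical helper: count blocks that carry cache_control."""
    message_blocks = [b for m in request["messages"] for b in m["content"]]
    blocks = request["tools"] + request["system"] + message_blocks
    return sum("cache_control" in block for block in blocks)


print(count_breakpoints(params))  # 3
```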

Setting Up Tool Schema Caching

To cache tool schemas, add a cache_control field to the last tool in your list. That single breakpoint covers every tool before it as well. Here's how to do it without modifying your original tool schemas:

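```python
# Assumes tools (a list of schemas) and params (the request dict) already exist
if tools:
    # Shallow-copy the list and its last schema so the originals stay untouched
    tools_clone = tools.copy()
    last_tool = tools_clone[-1].copy()
    # Place the cache breakpoint on the last tool
    last_tool["cache_control"] = {"type": "ephemeral"}
    tools_clone[-1] = last_tool
    params["tools"] = tools_clone
```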

This approach copies both the tools list and the last tool schema before adding the cache_control field, so your original tool definitions stay unchanged. Without the copies, reordering your tools later would leave a stale cache_control field on a tool that is no longer last, adding a breakpoint you didn't intend.
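A small comparison shows what the copies protect against. This is a minimal sketch: the function names are hypothetical, and tool_a and tool_b are stripped-down placeholder schemas.

```python
def mark_in_place(tools):
    """Hypothetical unsafe version: mutates the caller's last schema."""
    tools[-1]["cache_control"] = {"type": "ephemeral"}
    return tools


def mark_copy(tools):
    """Hypothetical safe version: marks a copy and leaves the input alone."""
    tools_clone = tools.copy()
    last_tool = tools_clone[-1].copy()
    last_tool["cache_control"] = {"type": "ephemeral"}
    tools_clone[-1] = last_tool
    return tools_clone


def breakpoints_after_reorder(mark):
    """Mark once, reverse the list, mark again, and count breakpoints."""
    tools = [{"name": "tool_a"}, {"name": "tool_b"}]  # placeholder schemas
    mark(tools)
    tools.reverse()
    return sum("cache_control" in tool for tool in mark(tools))


print(breakpoints_after_reorder(mark_in_place))  # 2
print(breakpoints_after_reorder(mark_copy))      # 1
```

Shallow copies are enough here because the only write is a new top-level key on the last schema.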

System Prompt Caching

For system prompts, you need to structure the system parameter as a list with a text block that includes the cache control field:

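```python
# Assumes system (a string) and params (the request dict) already exist
if system:
    # A plain string can't carry cache_control, so wrap it in a text block
    params["system"] = [
        {
            "type": "text",
            "text": system,
            "cache_control": {"type": "ephemeral"},
        }
    ]
```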

Understanding Cache Behavior

On your first request with cacheable content, cache_creation_input_tokens in the response's usage field shows how many tokens Claude wrote to the cache. On subsequent requests with identical content, those tokens are counted under cache_read_input_tokens instead.
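To check whether caching is working, you can classify each response by these two fields. In this sketch, cache_status is a hypothetical helper, SimpleNamespace stands in for a real response's usage object, and the token counts are made-up placeholders.

```python
from types import SimpleNamespace


def cache_status(usage):
    """Hypothetical helper: summarize what the cache did for one response."""
    # Treat a missing or None field as zero
    written = getattr(usage, "cache_creation_input_tokens", 0) or 0
    read = getattr(usage, "cache_read_input_tokens", 0) or 0
    if written and read:
        return "read and write"
    if written:
        return "write"
    if read:
        return "read"
    return "no caching"


# Placeholder usage objects with made-up token counts
first = SimpleNamespace(cache_creation_input_tokens=2000, cache_read_input_tokens=0)
second = SimpleNamespace(cache_creation_input_tokens=0, cache_read_input_tokens=2000)

print(cache_status(first))   # write
print(cache_status(second))  # read
```

With a real response, you would pass response.usage in place of the placeholders.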

If a request contains both cached and new content, you can see cache reads and cache writes together. For example, if you keep the same tool schemas but change the system prompt, you'll read the tools from the cache while writing the new system prompt to it. You only get that partial read when the tools alone reach the model's minimum cacheable length, because a breakpoint writes nothing if the content up to that point is shorter than the minimum.
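The partial read can be sketched with a toy simulation. The simulate function and all token counts are hypothetical, and the 4,096-token minimum is the one for Claude Haiku 4.5, since the minimum depends on the model.

```python
MIN_TOKENS = 4096  # Claude Haiku 4.5; the minimum varies by model


def simulate(segments, cache):
    """Hypothetical model: segments are (content, tokens), each ending in a
    breakpoint. Returns (tokens read, tokens written)."""
    prefix, total, read = (), 0, 0
    for content, tokens in segments:
        prefix += (content,)
        total += tokens
        if total < MIN_TOKENS:
            continue  # prefix too short: this breakpoint writes nothing
        if prefix in cache:
            read = total  # longest matching prefix so far
        else:
            cache.add(prefix)
    written = total - read if total >= MIN_TOKENS else 0
    return read, written


# Tools alone reach the minimum, so they get their own cache entry
cache = set()
simulate([("tools", 5000), ("system v1", 600)], cache)
long_tools = simulate([("tools", 5000), ("system v2", 600)], cache)
print(long_tools)  # (5000, 600)

# Tools alone are too short, so changing the system prompt rewrites everything
cache = set()
simulate([("tools", 300), ("system v1", 3900)], cache)
short_tools = simulate([("tools", 300), ("system v2", 3900)], cache)
print(short_tools)  # (0, 4200)
```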

Cache Invalidation

The cache matches content exactly. Modifying even a single character in a tool description, system prompt, or any other cached content invalidates that cache entry, along with the entries for everything that comes after it in the request. Claude then treats the changed portion as new content and creates a fresh cache entry.
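Because tools come first, then the system prompt, then messages, where you make an edit decides how much of the cache you lose. A minimal sketch, assuming a running hash as a stand-in for the real cache key (both function names and the section strings are hypothetical):

```python
import hashlib


def prefix_keys(sections):
    """Hypothetical helper: one key per breakpoint, covering all prior content."""
    digest = hashlib.sha256()
    keys = []
    for section in sections:
        digest.update(section.encode("utf-8") + b"\0")  # separator byte
        keys.append(digest.hexdigest())
    return keys


def still_valid(before, after):
    """Report which breakpoints keep the same key after an edit."""
    return [a == b for a, b in zip(prefix_keys(before), prefix_keys(after))]


base = ["tools", "system", "messages"]
print(still_valid(base, ["tools!", "system", "messages"]))  # [False, False, False]
print(still_valid(base, ["tools", "system!", "messages"]))  # [True, False, False]
print(still_valid(base, ["tools", "system", "messages!"]))  # [True, True, False]
```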

This sensitivity means you should be thoughtful about what you cache. Tool schemas and system prompts that remain stable across many requests are ideal candidates. Dynamic content that changes frequently won't benefit from caching.
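One way to apply this is to split the system prompt so that stable text sits before the breakpoint and changing text sits after it. This is a sketch: build_system, the instruction text, and the timestamps are hypothetical.

```python
def build_system(stable, dynamic):
    """Hypothetical helper: cache the stable block, leave the dynamic one out."""
    return [
        # Same on every request, so it carries the breakpoint
        {"type": "text", "text": stable, "cache_control": {"type": "ephemeral"}},
        # Changes often, so it goes after the breakpoint
        {"type": "text", "text": dynamic},
    ]


instructions = "You are a helpful assistant."  # placeholder for a long prompt
morning = build_system(instructions, "Current time: 09:00")
later = build_system(instructions, "Current time: 09:02")

print(morning[0] == later[0])  # True
print(morning[1] == later[1])  # False
```

If the timestamp were part of the first block, every new value would change the cached content and force another write.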

Practical Implementation

In practice, you'll want to build caching into your chat functions by default. Most applications reuse the same tool schemas and system prompts across requests, which makes them good candidates for caching. The speed and cost benefits add up when many requests begin with the same content.
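Putting the tool and system prompt snippets together, a chat function with caching on by default could look like this. It is a minimal sketch: the chat signature and the max_tokens default are assumptions, and client is assumed to expose messages.create, as the Anthropic Python SDK client does.

```python
def chat(client, model, messages, system=None, tools=None, max_tokens=1000):
    """Hypothetical wrapper that adds cache breakpoints before sending."""
    params = {"model": model, "max_tokens": max_tokens, "messages": messages}

    if tools:
        # Rebuild the last schema as a new dict so the caller's tools are unchanged
        last_tool = {**tools[-1], "cache_control": {"type": "ephemeral"}}
        params["tools"] = [*tools[:-1], last_tool]

    if system:
        # Wrap the string in a text block so it can carry a breakpoint
        params["system"] = [
            {"type": "text", "text": system, "cache_control": {"type": "ephemeral"}}
        ]

    # Assumption: client follows the Anthropic SDK's messages.create interface
    return client.messages.create(**params)
```

Keeping the breakpoints inside the wrapper means callers pass plain strings and schemas, and every call site gets the same caching behavior.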

Remember that caching is most valuable when you repeatedly send the same content. Real applications do this constantly, especially with tool schemas and system prompts, so adding caching early in development pays off as your application scales.
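A quick estimate shows why repetition matters. This sketch assumes a cache write costs 1.25 times the base input price and a cache read costs 0.1 times (check current pricing), and that every follow-up request arrives before the entry expires. The relative_cost helper is hypothetical.

```python
WRITE_MULTIPLIER = 1.25  # assumption: check current pricing
READ_MULTIPLIER = 0.1    # assumption: check current pricing


def relative_cost(requests):
    """Cost of the repeated content, where one uncached send costs 1.0."""
    cached = WRITE_MULTIPLIER + READ_MULTIPLIER * (requests - 1)
    return cached, float(requests)


for n in (1, 2, 10):
    cached, uncached = relative_cost(n)
    print(f"{n} requests: {cached:.2f} cached vs {uncached:.2f} uncached")
# 1 requests: 1.25 cached vs 1.00 uncached
# 2 requests: 1.35 cached vs 2.00 uncached
# 10 requests: 2.15 cached vs 10.00 uncached
```

Under these assumptions, caching costs slightly more for content you send once and is already cheaper by the second request.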