Prompt engineering means taking a prompt you've written and improving it to get more reliable, higher-quality outputs. The process is iterative: start with a basic prompt, evaluate its performance, then systematically apply engineering techniques to improve it.

[Figure: Prompt evaluation (automated testing of prompts) leads to prompt engineering practices such as structuring with XML tags.]

The Iterative Improvement Process

The approach follows a clear cycle that you can repeat until you achieve your desired results:

[Figure: The five prompt engineering steps, with the last two repeated, and a note to use the improved eval pipeline in 001_prompting.ipynb.]

  1. Set a goal - Define what you want your prompt to accomplish
  2. Write an initial prompt - Create a basic first attempt
  3. Evaluate the prompt - Test it against your criteria
  4. Apply prompt engineering techniques - Use specific methods to improve performance
  5. Re-evaluate - Verify that your changes actually improved the results

Repeat the last two steps until you're satisfied with the performance. Each iteration should aim for a measurable improvement in your evaluation scores, and the re-evaluation step tells you whether it delivered one.
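The cycle can be sketched as a short loop. This is a minimal sketch, assuming each technique is a function that rewrites the prompt and the evaluator returns a single score out of 10. The names improve_prompt and fake_evaluate, the keyword scoring, and the target of 8 are hypothetical; a real evaluator would run the prompt against a model and grade the outputs.

```python
from typing import Callable


def improve_prompt(
    prompt: str,
    techniques: list[Callable[[str], str]],
    evaluate: Callable[[str], float],
    target: float,  # Step 1: the goal, expressed here as a target score
) -> tuple[str, list[float]]:
    """Apply techniques one at a time until the score reaches the target."""
    scores = [evaluate(prompt)]  # Step 3: evaluate the initial prompt
    for technique in techniques:
        if scores[-1] >= target:
            break  # Goal met, so stop iterating
        prompt = technique(prompt)  # Step 4: apply one technique
        scores.append(evaluate(prompt))  # Step 5: re-evaluate
    return prompt, scores


def fake_evaluate(prompt: str) -> float:
    """Hypothetical stand-in: 2 points, plus 2 per keyword in the prompt."""
    keywords = ["calorie", "macronutrient", "timing"]
    return 2.0 + 2.0 * sum(word in prompt for word in keywords)


# Hypothetical techniques that each add one instruction to the prompt.
techniques = [
    lambda p: p + "\nInclude a daily calorie total.",
    lambda p: p + "\nInclude a macronutrient breakdown.",
    lambda p: p + "\nList meals with portions and timing.",
]

initial_prompt = "What should this person eat?"  # Step 2: basic first attempt
final_prompt, history = improve_prompt(
    initial_prompt, techniques, fake_evaluate, target=8.0
)
print(history)  # [2.0, 4.0, 6.0, 8.0]
```

Keeping the full score history, rather than only the latest score, lets you see which step moved the number.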

Example: Meal Planning for Athletes

Let's walk through a practical example. The goal is to create a prompt that generates a one-day meal plan for athletes based on their physical characteristics and requirements.

[Figure: Example input of height 180cm, weight 75kg, goal "maintain weight and improve power", and lactose intolerance, with an output of about 3000 calories.]

The prompt takes four inputs (height, weight, goal, and dietary restrictions) and should produce a complete meal plan with a caloric total, a macronutrient breakdown, and specific meals with portions and timing.
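One way to represent a single athlete is a plain dictionary. This sketch uses the example values above and the key names that the prompt template in this lesson expects; storing every value as a string and the missing_inputs helper are assumptions added for illustration.

```python
# The four fields the meal planning prompt reads.
REQUIRED_KEYS = ("height", "weight", "goal", "restrictions")

# Assumption: values are stored as strings with their units included.
prompt_inputs = {
    "height": "180cm",
    "weight": "75kg",
    "goal": "maintain weight and improve power",
    "restrictions": "lactose intolerance",
}


def missing_inputs(case: dict[str, str]) -> list[str]:
    """Hypothetical helper: list required fields that are absent or empty."""
    return [key for key in REQUIRED_KEYS if not case.get(key)]


print(missing_inputs(prompt_inputs))  # []
print(missing_inputs({"height": "180cm"}))  # ['weight', 'goal', 'restrictions']
```

Checking inputs up front helps ensure that a low score reflects the prompt rather than an incomplete test case.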

Setting Up the Evaluation Framework

To measure improvement systematically, you need an evaluation setup that tests every version of the prompt the same way. The framework includes:

  • Dataset generation - Create test cases that represent real-world scenarios
  • Automated scoring - Use consistent criteria to evaluate outputs
  • Performance tracking - Monitor improvements across iterations
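Here is a rough sketch of how the three pieces fit together. To keep it runnable without an API, it builds test cases by combining fixed values and scores outputs with a keyword check, where a real pipeline might use a model for both jobs. All function names, the extra input values, and the scoring terms are hypothetical.

```python
from itertools import product
from statistics import mean
from typing import Callable


def generate_dataset() -> list[dict[str, str]]:
    """Dataset generation: every combination of some illustrative values."""
    builds = [("180cm", "75kg"), ("165cm", "60kg")]
    goals = ["maintain weight and improve power", "build endurance"]
    restrictions = ["lactose intolerance", "none"]
    return [
        {"height": h, "weight": w, "goal": g, "restrictions": r}
        for (h, w), g, r in product(builds, goals, restrictions)
    ]


def score_output(output: str) -> float:
    """Automated scoring: assumed keyword check scaled to a 0-10 range."""
    terms = ("calories", "protein", "breakfast")
    return 10 * sum(term in output.lower() for term in terms) / len(terms)


# Performance tracking: average score for each prompt version.
history: dict[str, float] = {}


def evaluate(
    version: str,
    run_prompt: Callable[[dict[str, str]], str],
    dataset: list[dict[str, str]],
) -> float:
    """Score one prompt version on every case and record the average."""
    history[version] = mean([score_output(run_prompt(case)) for case in dataset])
    return history[version]


dataset = generate_dataset()
# Hypothetical canned replies standing in for model calls.
evaluate("v1", lambda case: "Eat a balanced diet.", dataset)
evaluate("v2", lambda case: "Breakfast: oats. 3000 calories, with protein.", dataset)
print(history)  # {'v1': 0.0, 'v2': 10.0}
```

Both versions run against the same dataset, which is what makes their scores comparable.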

When setting up your evaluator, be mindful of API rate limits. Start with low concurrency (1-3 simultaneous requests) and increase it only if you don't hit rate limit errors.
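One simple way to cap concurrency is a thread pool with a fixed number of workers. This is a minimal sketch using Python's standard library; run_all, max_concurrent, and fake_api_call are hypothetical names, and your evaluator may expose its own setting for the same limit.

```python
import time
from concurrent.futures import ThreadPoolExecutor
from typing import Callable


def run_all(
    cases: list[str],
    run_case: Callable[[str], str],
    max_concurrent: int = 2,  # Assumed default within the 1-3 range
) -> list[str]:
    """Run every case with at most max_concurrent calls in flight."""
    with ThreadPoolExecutor(max_workers=max_concurrent) as pool:
        # map returns results in the same order as the input cases.
        return list(pool.map(run_case, cases))


def fake_api_call(case: str) -> str:
    """Hypothetical stand-in for a model request."""
    time.sleep(0.01)  # Simulate network latency
    return f"plan for {case}"


results = run_all(["athlete A", "athlete B", "athlete C"], fake_api_call)
print(results)  # ['plan for athlete A', 'plan for athlete B', 'plan for athlete C']
```

Raising max_concurrent shortens a run but sends requests faster, so increase it one step at a time.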

Creating Your Initial Prompt

Start with something simple, even if you know it's not great. Here's an example of a basic first attempt:

What should this person eat?

- Height: {prompt_inputs["height"]}
- Weight: {prompt_inputs["weight"]}
- Goal: {prompt_inputs["goal"]}
- Dietary restrictions: {prompt_inputs["restrictions"]}

This prompt is intentionally basic: it never asks for a one-day plan or says what the answer should contain, so it will likely produce poor results. That's exactly what you want, because it gives you a clear baseline to improve from.
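The placeholders in the template look like Python f-string expressions, so one way to fill them in is to wrap the text in a function. This is a sketch under that assumption; the name build_prompt is hypothetical, and the call that sends the prompt to a model is left out.

```python
def build_prompt(prompt_inputs: dict[str, str]) -> str:
    """Hypothetical helper: fill the baseline template with one test case."""
    return f"""What should this person eat?

- Height: {prompt_inputs["height"]}
- Weight: {prompt_inputs["weight"]}
- Goal: {prompt_inputs["goal"]}
- Dietary restrictions: {prompt_inputs["restrictions"]}
"""


# Values taken from the athlete example in this lesson.
prompt = build_prompt({
    "height": "180cm",
    "weight": "75kg",
    "goal": "maintain weight and improve power",
    "restrictions": "lactose intolerance",
})
print(prompt)
```

With the template isolated in one function, each later iteration changes only this text while the rest of the evaluation stays fixed.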

Establishing Evaluation Criteria

Define specific criteria that your prompt should meet. For the meal planning example, good output should include:

  • Daily caloric total
  • Macronutrient breakdown
  • Meals with exact foods, portions, and timing

These criteria help the evaluation model (the model that grades each output) score consistently, and they give you clear targets for improvement.
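A minimal sketch of passing the criteria to a grading model might look like this. The wording of the grading prompt, the XML tag names, the JSON reply format, and both function names are assumptions for illustration, and a canned reply stands in for the real model call.

```python
import json

CRITERIA = [
    "Daily caloric total",
    "Macronutrient breakdown",
    "Meals with exact foods, portions, and timing",
]


def build_grading_prompt(output: str, criteria: list[str]) -> str:
    """Hypothetical helper: ask a model to grade output against the criteria."""
    criteria_text = "\n".join(f"- {item}" for item in criteria)
    return (
        "Grade the meal plan from 1 to 10 against the criteria.\n"
        f"<criteria>\n{criteria_text}\n</criteria>\n"
        f"<meal_plan>\n{output}\n</meal_plan>\n"
        'Reply with JSON only: {"score": <number>, "reasoning": "<text>"}'
    )


def parse_grade(reply: str) -> tuple[float, str]:
    """Read the assumed JSON reply and reject scores outside 1-10."""
    data = json.loads(reply)
    score = float(data["score"])
    if not 1 <= score <= 10:
        raise ValueError(f"score out of range: {score}")
    return score, data["reasoning"]


grading_prompt = build_grading_prompt("Eat lean protein and vegetables.", CRITERIA)

# Canned reply standing in for the grading model's response.
reply = '{"score": 2, "reasoning": "No calorie total or meal timing."}'
score, reasoning = parse_grade(reply)
print(score, reasoning)  # 2.0 No calorie total or meal timing.
```

Asking for reasoning alongside the score gives you feedback to act on, not just a number.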

Measuring Baseline Performance

Run your initial prompt through the evaluation framework. Don't be discouraged by low scores. A score of 2.3 out of 10 is a useful starting point because it leaves plenty of room to show improvement.

[Figure: Prompt Evaluation Report showing 50 test cases, an average score of 2.3 out of 10, a 0.0 percent pass rate, and one row per test case.]
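The headline numbers in a report like this can be computed from the per-case scores. In this sketch the passing threshold of 7, the summarize function, and the sample scores are all assumptions; they are not taken from the report, and your framework may define a pass differently.

```python
from statistics import mean


def summarize(scores: list[float], pass_threshold: float = 7.0) -> dict[str, float]:
    """Hypothetical helper: case count, average score, and pass rate (percent)."""
    # Assumption: a case passes when its score reaches the threshold.
    passed = sum(score >= pass_threshold for score in scores)
    return {
        "cases": len(scores),
        "average": mean(scores),
        "pass_rate": 100 * passed / len(scores),
    }


# Illustrative scores only, not real evaluation results.
summary = summarize([2, 3, 1, 8, 4])
print(f"Average {summary['average']:.1f}/10, pass rate {summary['pass_rate']:.1f}%")
# Average 3.6/10, pass rate 20.0%
```

The two numbers answer different questions: the average can rise while the pass rate stays at zero if outputs improve without yet reaching the threshold.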

Analyzing Results

Most evaluation frameworks generate detailed reports showing how each test case performed. These reports typically include:

  • Individual test case results - See exactly what the model produced
  • Scoring breakdown - Understand why certain outputs scored poorly
  • Reasoning - Get feedback on what's missing or incorrect

Use this detailed feedback to identify specific areas where your prompt needs improvement. Look for patterns across multiple test cases to understand systematic issues rather than one-off problems.
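One way to separate systematic issues from one-off problems is to count how often each issue appears across test cases. This sketch assumes you have already tagged each result with a short list of issues; the result format, the sample data, the 50 percent cutoff, and the name systematic_issues are all hypothetical.

```python
from collections import Counter


def systematic_issues(
    results: list[dict], min_share: float = 0.5
) -> list[tuple[str, int]]:
    """Return issues seen in at least min_share of cases, most frequent first."""
    counts = Counter(issue for result in results for issue in result["issues"])
    return [
        (issue, count)
        for issue, count in counts.most_common()
        if count / len(results) >= min_share
    ]


# Illustrative results only; the "issues" field is an assumed format.
results = [
    {"case": 1, "issues": ["no macronutrient breakdown", "no meal timing"]},
    {"case": 2, "issues": ["no macronutrient breakdown"]},
    {"case": 3, "issues": ["no meal timing", "ignored dietary restriction"]},
    {"case": 4, "issues": ["no macronutrient breakdown"]},
]

print(systematic_issues(results))
# [('no macronutrient breakdown', 3), ('no meal timing', 2)]
```

The most frequent issue is usually a sensible target for the next prompt change.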

Next Steps

With your baseline established and your evaluation framework in place, you're ready to start applying specific prompt engineering techniques. A technique is worth keeping when it measurably improves your evaluation scores and moves you closer to the output quality you want.

The key is to make one change at a time, evaluate its impact, then decide whether to keep it or try a different approach. Because only one thing changes between runs, you can tell which techniques work best for your use case.
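The keep-or-discard decision can be sketched as a case-by-case comparison of scores before and after a single change. The compare_runs name, the minimum gain of 0.5 points, and the sample scores are assumptions; model-graded scores can vary between runs, so a small threshold is one rough way to avoid keeping a change because of noise.

```python
from statistics import mean


def compare_runs(
    before: list[float], after: list[float], min_gain: float = 0.5
) -> tuple[bool, list[int]]:
    """Hypothetical helper: decide whether to keep a change and list regressions."""
    if len(before) != len(after):
        raise ValueError("both runs must use the same test cases")
    deltas = [new - old for old, new in zip(before, after)]
    # Assumption: keep the change only if the average gain reaches min_gain.
    keep = mean(deltas) >= min_gain
    # Indexes of test cases whose score dropped after the change.
    regressions = [i for i, delta in enumerate(deltas) if delta < 0]
    return keep, regressions


# Illustrative scores for four test cases, not real results.
keep, regressions = compare_runs(before=[2, 3, 2, 3], after=[5, 4, 6, 2])
print(keep, regressions)  # True [3]
```

Even when a change is kept, the regressed cases are worth reading, since they can point to a side effect the average hides.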