Prompts in the client

Lesson 58 · 7 min

The final step in building our MCP client is adding prompt support. This lets us list the prompts the server offers and retrieve a specific prompt with our argument values filled in.

Implementing List Prompts

The list_prompts method is straightforward. We call the session's own list_prompts method and return the prompts field of the result:

python
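from mcp import types  # at the top of the client module

async def list_prompts(self) -> list[types.Prompt]:
    # Ask the server for its prompts, then unwrap the result object
    result = await self.session().list_prompts()
    return result.prompts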
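
To see what this method gives us, here is a minimal sketch that runs without a server. The dataclasses are simplified stand-ins for the SDK's prompt types, and FakeSession, MCPClient, and describe are hypothetical names introduced for illustration. The sketch assumes each prompt carries a name, a description, and an optional list of arguments.

```python
import asyncio
from dataclasses import dataclass
from typing import Optional


# Assumption: simplified stand-ins for the SDK types, limited to the fields used here.
@dataclass
class PromptArgument:
    name: str
    required: bool = False


@dataclass
class Prompt:
    name: str
    description: str
    arguments: Optional[list[PromptArgument]] = None


@dataclass
class ListPromptsResult:
    prompts: list[Prompt]


class FakeSession:
    """Hypothetical session that returns a fixed list instead of calling a server."""

    async def list_prompts(self) -> ListPromptsResult:
        doc_id = PromptArgument(name="doc_id", required=True)
        fmt = Prompt("format", "Rewrites a document in Markdown", [doc_id])
        return ListPromptsResult(prompts=[fmt])


class MCPClient:
    """Hypothetical wrapper class holding the method from this lesson."""

    def __init__(self, session: FakeSession) -> None:
        self._session = session

    def session(self) -> FakeSession:
        return self._session

    async def list_prompts(self) -> list[Prompt]:
        result = await self.session().list_prompts()
        return result.prompts


def describe(prompt: Prompt) -> str:
    """Hypothetical helper: <arg> marks a required argument, [arg] an optional one."""
    parts = [f"/{prompt.name}"]
    for arg in prompt.arguments or []:  # a prompt may declare no arguments
        parts.append(f"<{arg.name}>" if arg.required else f"[{arg.name}]")
    return " ".join(parts)


prompts = asyncio.run(MCPClient(FakeSession()).list_prompts())
commands = [describe(p) for p in prompts]
print(commands)  # ['/format <doc_id>']
```

The listing holds only metadata, not the prompt text, but that is enough for a client to build a command menu and know which values to ask for.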

Getting Individual Prompts

The get_prompt method is more interesting because it carries arguments. When we request a specific prompt, we pass arguments that the server hands to the prompt function, which interpolates them into the prompt text. For example, if our server has a "format" prompt that expects a doc_id parameter, we provide that value in the arguments dictionary:

python
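async def get_prompt(self, prompt_name: str, args: dict[str, str]) -> list[types.PromptMessage]:
    # The server passes args to the prompt function and returns the rendered messages
    result = await self.session().get_prompt(prompt_name, args)
    return result.messages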

The method returns messages that form a conversation ready to be fed directly into Claude.
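
Because these messages arrive as SDK objects rather than plain dictionaries, a client usually maps them to role and content dictionaries before calling Claude. The sketch below shows one way to do that, assuming text-only content. TextContent and PromptMessage are simplified stand-ins for the SDK types, and to_claude_messages is a hypothetical helper.

```python
from dataclasses import dataclass
from typing import Any


# Assumption: simplified stand-ins for the SDK's message types.
@dataclass
class TextContent:
    text: str
    type: str = "text"


@dataclass
class PromptMessage:
    role: str  # "user" or "assistant"
    content: TextContent


def to_claude_messages(messages: list[PromptMessage]) -> list[dict[str, Any]]:
    """Hypothetical helper: turn prompt messages into role/content dictionaries."""
    converted = []
    for message in messages:
        # This sketch handles text only, so reject anything else explicitly.
        if message.content.type != "text":
            raise ValueError(f"unsupported content type: {message.content.type}")
        block = {"type": "text", "text": message.content.text}
        converted.append({"role": message.role, "content": [block]})
    return converted


# Made-up message standing in for the output of get_prompt.
sample = [PromptMessage("user", TextContent("Format this document."))]
claude_messages = to_claude_messages(sample)
print(claude_messages[0]["role"])  # user
```

Raising an error on unsupported content is safer than skipping it, since a silently dropped message would change the meaning of the prompt.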

How Prompt Arguments Work

When you define a prompt function in your MCP server, its parameters become the prompt's arguments. The dictionary you pass to get_prompt supplies their values, so its keys must match the parameter names. The server then calls the function with those values and returns the complete prompt with them substituted in.

[Figure: mcp_server.py code defining the "format" prompt, with its doc_id argument interpolated between document_id tags.]
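
The mapping from dictionary keys to function parameters can be sketched in plain Python. This is a simplified model of the server side, not the SDK's implementation: the prompt decorator, PROMPTS, argument_names, and render_prompt are hypothetical, and the prompt wording is made up. Only the names format, format_document, doc_id, and the document_id tags come from the lesson.

```python
import inspect
from typing import Callable

Messages = list[dict[str, str]]

# Hypothetical registry mapping prompt names to prompt functions.
PROMPTS: dict[str, Callable[..., Messages]] = {}


def prompt(name: str):
    """Hypothetical decorator that plays the role of @mcp.prompt."""
    def register(func: Callable[..., Messages]) -> Callable[..., Messages]:
        PROMPTS[name] = func
        return func
    return register


@prompt("format")
def format_document(doc_id: str) -> Messages:
    # Assumption: illustrative wording, not the course's exact prompt text.
    text = (
        "Rewrite this document in Markdown.\n"
        f"<document_id>{doc_id}</document_id>"
    )
    return [{"role": "user", "content": text}]


def argument_names(name: str) -> list[str]:
    """Read the prompt's arguments from its function signature."""
    return list(inspect.signature(PROMPTS[name]).parameters)


def render_prompt(name: str, args: dict[str, str]) -> Messages:
    """Pass each dictionary entry as the keyword argument of the same name."""
    return PROMPTS[name](**args)


print(argument_names("format"))  # ['doc_id']
rendered = render_prompt("format", {"doc_id": "report.txt"})  # made-up document ID
print(rendered[0]["content"])
```

In this sketch, a misspelled key such as "docid" raises a TypeError, because no parameter has that name.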

Testing the Implementation

Once implemented, you can test prompts through the CLI. When you type a forward slash, available prompts appear as commands. Selecting a prompt like "format" will prompt you to choose values for any required arguments (like selecting a document to format). The system then:

  1. Retrieves the prompt with your arguments interpolated
  2. Sends the complete prompt to Claude
  3. Claude executes any necessary tool calls to fulfill the request
  4. Returns the formatted result
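
These four steps can be sketched as a small loop. To keep it runnable offline, get_prompt, call_tool, and fake_claude are hypothetical stand-ins for the MCP session and the model, and the read_doc tool and sample document are made up. The dictionaries imitate the tool_use and tool_result blocks of Claude's Messages API.

```python
import asyncio
from typing import Any

DOCS = {"report.txt": "Quarterly report"}  # made-up document store


async def get_prompt(name: str, args: dict[str, str]) -> list[dict[str, Any]]:
    # Stand-in for the server rendering the prompt.
    text = f"Run {name} on <document_id>{args['doc_id']}</document_id>"
    return [{"role": "user", "content": text}]


async def call_tool(name: str, tool_input: dict[str, str]) -> str:
    # Stand-in for an MCP tool call; only the hypothetical read_doc tool exists.
    if name != "read_doc":
        raise ValueError(f"unknown tool: {name}")
    return DOCS[tool_input["doc_id"]]


async def fake_claude(messages: list[dict[str, Any]]) -> dict[str, Any]:
    # Scripted model: request the document first, then answer using its text.
    last = messages[-1]["content"]
    if isinstance(last, str):
        call = {"type": "tool_use", "id": "call_1", "name": "read_doc",
                "input": {"doc_id": "report.txt"}}
        return {"stop_reason": "tool_use", "content": [call]}
    answer = {"type": "text", "text": "# " + last[0]["content"]}
    return {"stop_reason": "end_turn", "content": [answer]}


async def run_prompt(name: str, args: dict[str, str], max_turns: int = 5) -> str:
    messages = await get_prompt(name, args)  # step 1: retrieve the prompt
    for _ in range(max_turns):
        response = await fake_claude(messages)  # step 2: send the conversation
        messages.append({"role": "assistant", "content": response["content"]})

        if response["stop_reason"] != "tool_use":
            # Step 4: no more tool requests, so return the final text.
            return "".join(b["text"] for b in response["content"] if b["type"] == "text")

        # Step 3: run each requested tool and send the results back as a user turn.
        results = []
        for block in response["content"]:
            if block["type"] == "tool_use":
                output = await call_tool(block["name"], block["input"])
                results.append({"type": "tool_result",
                                "tool_use_id": block["id"], "content": output})
        messages.append({"role": "user", "content": results})
    raise RuntimeError("too many tool-use turns")


result = asyncio.run(run_prompt("format", {"doc_id": "report.txt"}))
print(result)  # prints: # Quarterly report
```

Steps 2 and 3 repeat until the model stops asking for tools. The max_turns cap is a precaution against a conversation that never finishes.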

[Figure: MCP server code in which @mcp.prompt names a "format" prompt that rewrites a document in Markdown, implemented by the format_document function.]

Prompts in Practice

Prompts define reusable sets of user and assistant messages that clients can invoke. They should be high-quality, well-tested, and relevant to your MCP server's purpose. Think of them as pre-built workflows that combine your server's tools and resources to accomplish specific tasks.

The prompt system cleanly separates prompt logic (defined on the server) from execution (handled by the client and Claude). Because the client discovers prompts at runtime, you can add multi-step workflows on the server, and users can trigger them with simple commands.
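
One way to picture this separation is a client command handler that knows nothing about individual prompts. In the sketch below, PromptServer, handle_command, and the summarize prompt are all hypothetical, and it assumes the values typed after a command match the prompt's arguments in order.

```python
import inspect
import shlex
from typing import Callable

Messages = list[dict[str, str]]


class PromptServer:
    """Hypothetical server side: owns the prompt names, arguments, and wording."""

    def __init__(self) -> None:
        self._prompts: dict[str, Callable[..., Messages]] = {}

    def add(self, name: str, func: Callable[..., Messages]) -> None:
        self._prompts[name] = func

    def list_prompts(self) -> dict[str, list[str]]:
        # Expose only metadata: each prompt name and its argument names.
        return {name: list(inspect.signature(func).parameters)
                for name, func in self._prompts.items()}

    def get_prompt(self, name: str, args: dict[str, str]) -> Messages:
        return self._prompts[name](**args)


def handle_command(server: PromptServer, line: str) -> Messages:
    """Hypothetical client side: works for any prompt the server lists."""
    name, *values = shlex.split(line.removeprefix("/"))
    params = server.list_prompts()[name]
    if len(values) != len(params):
        raise ValueError(f"/{name} expects: {' '.join(params)}")
    # Assumption: values are typed in the same order as the parameters.
    return server.get_prompt(name, dict(zip(params, values)))


def summarize(doc_id: str, audience: str) -> Messages:
    # Made-up prompt that mixes user and assistant messages.
    return [
        {"role": "user", "content": f"Summarize <document_id>{doc_id}</document_id>."},
        {"role": "assistant", "content": "Who is the summary for?"},
        {"role": "user", "content": audience},
    ]


server = PromptServer()
server.add("summarize", summarize)
conversation = handle_command(server, '/summarize report.txt "new hires"')
print([m["role"] for m in conversation])  # ['user', 'assistant', 'user']
```

Registering another prompt on the server makes a new command available with no change to handle_command.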