Providing examples in your prompts is one of the most effective prompt engineering techniques you'll use. You give Claude sample input/output pairs to guide its responses: a single pair is called "one-shot" prompting, and several pairs are called "multi-shot" prompting.

How Examples Work

Let's look at a sentiment analysis example. Say you want Claude to categorize whether a tweet is positive or negative:

[Figure: A prompt that wraps the tweet quoted below in <input_tweet> tags and asks for "Positive" or "Negative".]

The challenge here is sarcasm. A tweet like "Yeah, sure, that was the best movie I've seen since 'Plan 9 from Outer Space'" reads as positive on the surface, but it's actually negative: Plan 9 is a famously terrible film, so the praise is sarcastic.
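
A starting prompt with no examples might look like this minimal sketch. The <input_tweet> tag and the two labels come from the lesson; the function name and the instruction wording are assumptions made for illustration.

```python
def build_baseline_prompt(tweet: str) -> str:
    """Hypothetical helper: build a prompt with the task and tweet, but no examples."""
    # Assumption: the instruction wording here is illustrative.
    return (
        "Categorize the sentiment of this tweet:\n"
        f"<input_tweet>\n{tweet}\n</input_tweet>\n"
        'Respond with only "Positive" or "Negative".'
    )


tweet = "Yeah, sure, that was the best movie I've seen since 'Plan 9 from Outer Space'"
baseline_prompt = build_baseline_prompt(tweet)
print(baseline_prompt)
```

Nothing in this prompt hints that a phrase like "best movie" can be meant ironically, so Claude has to work that out on its own.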

Adding Examples to Your Prompt

To handle this, you can add examples that show Claude how to respond correctly:

[Figure: The sentiment prompt with two examples added: "Great game tonight!" labeled "Positive" and a sarcastic tweet labeled "Negative".]

The key elements are:

  • Clear introduction: "Here is an example input with an ideal response"
  • XML tags for structure: <sample_input> and <ideal_output>
  • Concrete examples that demonstrate the desired behavior
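
These three elements can be combined as in the sketch that follows. The tag names, the introduction sentence, and both tweets appear in this lesson; the helper names, the task wording, and the choice of the flight delay tweet as the sarcastic example are assumptions.

```python
def format_example(sample_input: str, ideal_output: str) -> str:
    """Hypothetical helper: introduce one pair and wrap each half in XML tags."""
    return (
        "Here is an example input with an ideal response:\n"
        f"<sample_input>\n{sample_input}\n</sample_input>\n"
        f"<ideal_output>\n{ideal_output}\n</ideal_output>"
    )


def build_prompt(tweet: str, examples: list[tuple[str, str]]) -> str:
    """Hypothetical helper: one example is one-shot, several are multi-shot."""
    # Assumption: the task wording is illustrative.
    task = 'Categorize the tweet below as "Positive" or "Negative".'
    target = f"<input_tweet>\n{tweet}\n</input_tweet>"
    shots = [format_example(text, label) for text, label in examples]
    # Separate the task, the tweet, and each example with a blank line.
    return "\n\n".join([task, target, *shots])


examples = [
    ("Great game tonight!", "Positive"),
    # Assumption: this stands in for the sarcastic example.
    ("Oh yeah, I really needed a flight delay tonight! Excellent!", "Negative"),
]
prompt = build_prompt(
    "Yeah, sure, that was the best movie I've seen since 'Plan 9 from Outer Space'",
    examples,
)
print(prompt)
```

Using different tags for the examples and for the real tweet keeps it clear which text is a demonstration and which text Claude should classify.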

Handling Corner Cases

Multi-shot prompting is most useful for edge cases, where the surface reading of an input points to the wrong answer. For the sarcasm problem, you might add:

Be especially careful with tweets that contain sarcasm.
For example:
<sample_input>
Oh yeah, I really needed a flight delay tonight! Excellent!
</sample_input>
<ideal_output>
Negative
</ideal_output>

This gives Claude a clear pattern for recognizing sarcastic tweets that it might otherwise misclassify as positive.
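
One way to manage corner cases is to store each warning together with the example that illustrates it, then append them to a base prompt. This is a minimal sketch: the sarcasm text is from the lesson, while the CornerCase type, add_corner_cases, and the base prompt wording are hypothetical.

```python
from dataclasses import dataclass


@dataclass(frozen=True)
class CornerCase:
    """Hypothetical record pairing a warning with a demonstration of it."""
    warning: str
    sample_input: str
    ideal_output: str


def add_corner_cases(prompt: str, cases: list[CornerCase]) -> str:
    """Append each warning, followed directly by its example, to the prompt."""
    sections = [prompt]
    for case in cases:
        sections.append(
            f"{case.warning}\nFor example:\n"
            f"<sample_input>\n{case.sample_input}\n</sample_input>\n"
            f"<ideal_output>\n{case.ideal_output}\n</ideal_output>"
        )
    return "\n\n".join(sections)


sarcasm = CornerCase(
    warning="Be especially careful with tweets that contain sarcasm.",
    sample_input="Oh yeah, I really needed a flight delay tonight! Excellent!",
    ideal_output="Negative",
)
# Assumption: the base prompt wording is illustrative.
base_prompt = 'Categorize the tweet as "Positive" or "Negative".'
prompt = add_corner_cases(base_prompt, [sarcasm])
print(prompt)
```

The warning names the trap and the example shows how to resolve it, so keeping them adjacent lets each support the other.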

Complex Output Formats

Examples are especially valuable when you need Claude to produce structured output like JSON objects or detailed reports. Instead of just describing the format, you show exactly what good output looks like.
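
As a minimal sketch, suppose the sentiment task should return a JSON object instead of a single word. The field names (sentiment, sarcastic), the helper name, and the instruction wording are assumptions for illustration.

```python
import json


def format_json_example(sample_input: str, ideal_output: dict) -> str:
    """Hypothetical helper: show a JSON object as the ideal output."""
    # json.dumps ensures the demonstrated output is valid JSON.
    rendered = json.dumps(ideal_output, indent=2)
    return (
        f"<sample_input>\n{sample_input}\n</sample_input>\n"
        f"<ideal_output>\n{rendered}\n</ideal_output>"
    )


# Assumption: these two fields are an illustrative schema.
ideal = {"sentiment": "Negative", "sarcastic": True}
example = format_json_example(
    "Oh yeah, I really needed a flight delay tonight! Excellent!", ideal
)
prompt = f"Respond with a JSON object shaped like this example:\n{example}"
print(prompt)
```

Generating the example from a real object, rather than typing it by hand, avoids showing Claude a malformed sample such as one with a trailing comma.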

Finding Good Examples from Evaluations

When running prompt evaluations, look for your highest-scoring outputs in the HTML report:

[Figure: Prompt Evaluation Report. Each row lists a meal plan test case, its criteria, Claude's output, and a score; the scores shown are 10 and 8.]

Find the outputs that scored 10 (or the highest score in your report) and copy those input/output pairs into your prompt as examples. This shows Claude what "perfect" looks like for your specific task.
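
If your evaluation results are also available as data, the same selection can be scripted. This sketch assumes each result is a dictionary with input, output, and score keys; that layout, the function name, and the placeholder values are hypothetical, so adapt them to whatever your evaluation produces.

```python
def best_examples(results: list[dict], limit: int = 2) -> list[tuple[str, str]]:
    """Hypothetical helper: return input/output pairs that share the top score."""
    if not results:
        return []
    # Use the highest score present, since a run may contain no perfect 10.
    top_score = max(result["score"] for result in results)
    winners = [result for result in results if result["score"] == top_score]
    return [(result["input"], result["output"]) for result in winners[:limit]]


# Assumption: placeholder records in a hypothetical layout, not real report data.
results = [
    {"input": "test case A", "output": "meal plan A", "score": 10},
    {"input": "test case B", "output": "meal plan B", "score": 8},
]
examples = best_examples(results)
print(examples)  # [('test case A', 'meal plan A')]
```

The limit parameter caps how many pairs are kept, which matters when each output is as long as a full meal plan.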

Adding Context to Examples

For even better results, explain why an example is ideal. Add a brief explanation right after the closing tag of the sample output:

</ideal_output>
This meal plan is well-structured, provides detailed information on food choices and quantities, and aligns with the athlete's goals and restrictions.

This reinforces the specific qualities that make the output valuable.
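
A full example with its explanation might be assembled as in this minimal sketch. The explanation text is from the lesson; the helper name and the bracketed placeholders for the input and output are assumptions.

```python
def format_explained_example(sample_input: str, ideal_output: str, reason: str = "") -> str:
    """Hypothetical helper: render an example, then an optional note on why it is ideal."""
    example = (
        f"<sample_input>\n{sample_input}\n</sample_input>\n"
        f"<ideal_output>\n{ideal_output}\n</ideal_output>"
    )
    # The reason goes after the closing tag, so it is not part of the sample output.
    return f"{example}\n{reason}" if reason else example


reason = (
    "This meal plan is well-structured, provides detailed information on food "
    "choices and quantities, and aligns with the athlete's goals and restrictions."
)
# Assumption: placeholders stand in for a real high-scoring input/output pair.
example = format_explained_example("[athlete details]", "[meal plan]", reason)
print(example)
```

Keeping the explanation outside the <ideal_output> tags matters: text inside them is what Claude is being shown to imitate.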

Best Practices

  • Use XML tags to clearly structure your examples
  • Start simple with one-shot prompting, then add more examples as needed
  • Focus on edge cases that Claude might struggle with
  • Include reasoning about why examples are good when possible
  • Test iteratively: add examples based on evaluation results
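
The iterative step can be sketched as a check that collects the cases your prompt gets wrong. Everything named here is hypothetical, and keyword_classifier is only a stand-in for a real call to Claude, written to miss sarcasm so there is something to collect.

```python
from typing import Callable


def find_failures(
    cases: list[tuple[str, str]], classify: Callable[[str], str]
) -> list[tuple[str, str]]:
    """Hypothetical helper: return the (input, expected) pairs that were misclassified."""
    return [(text, expected) for text, expected in cases if classify(text) != expected]


def keyword_classifier(tweet: str) -> str:
    """Assumption: a naive stand-in for Claude that takes positive words literally."""
    positive_words = ("great", "excellent", "best")
    lowered = tweet.lower()
    return "Positive" if any(word in lowered for word in positive_words) else "Negative"


cases = [
    ("Great game tonight!", "Positive"),
    ("Oh yeah, I really needed a flight delay tonight! Excellent!", "Negative"),
]
# Each failure, paired with its correct label, is a candidate example for the next round.
candidates = find_failures(cases, keyword_classifier)
print(candidates)
```

Once a case becomes an example in the prompt, Claude has seen its answer, so judge the next round on cases the prompt does not contain.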

Examples work because they show rather than tell. Instead of trying to describe every nuance of what you want, you demonstrate it directly. This makes your prompts more reliable and conveys requirements that are hard to put into words.