Claude Academy
Quiz 1 of 9 · Claude with Google Cloud's Vertex AI
Quiz on accessing Claude with the API
5 min
Accessing Claude with the API
Accessing the API
Vertex AI setup
Making a request
Multi-turn conversations
System prompts
Temperature
Response streaming
Controlling model output
Structured data
Quiz on accessing Claude with the API

Prompt evaluation
Prompt evaluation
A typical eval workflow
Generating test datasets
Running the eval
Model-based grading
Code-based grading
Quiz on prompt evaluation

Prompt engineering techniques
Prompt engineering
Being clear and direct
Being specific
Structure with XML tags
Providing examples
Quiz on prompt engineering techniques

Tool use with Claude
Introducing tool use
Project overview
Tool functions
Tool schemas
Handling message blocks
Sending tool results
Multi-turn conversations with tools
Implementing multiple turns
Using multiple tools
The batch tool
Tools for structured data
The text edit tool
The web search tool
Quiz on tool use with Claude

Retrieval Augmented Generation
Introducing Retrieval Augmented Generation
Text chunking strategies
Text embeddings
The full RAG flow
Implementing the RAG flow
BM25 lexical search
A multi-index RAG pipeline
Reranking results
Contextual retrieval
Quiz on Retrieval Augmented Generation

Features of Claude
Extended thinking
Image support
Citations
Prompt caching
Rules of prompt caching
Prompt caching in action
Quiz on features of Claude

Model Context Protocol
Introducing MCP
MCP clients
Project setup
Defining tools with MCP
The server inspector
Implementing a client
Defining resources
Accessing resources
Defining prompts
Prompts in the client
MCP review
Quiz on Model Context Protocol

Agents and workflows
Agents and workflows
Parallelization workflows
Chaining workflows
Routing workflows
Agents and tools
Environment inspection
Workflows vs agents
Quiz on agents and workflows

Final assessment
Final assessment quiz
Completion badge