Claude Academy
Quiz 8 of 9 · Claude with Google Cloud's Vertex AI
Quiz on agents and workflows
Quiz 8 · 5 min
Previous lesson: Workflows vs agents
Next lesson: Final assessment quiz

Accessing Claude with the API
  Accessing the API
  Vertex AI Setup
  Making a request
  Multi-turn conversations
  System prompts
  Temperature
  Response streaming
  Controlling model output
  Structured data
  Quiz on accessing Claude with the API

Prompt evaluation
  Prompt evaluation
  A typical eval workflow
  Generating test datasets
  Running the eval
  Model based grading
  Code based grading
  Quiz on prompt evaluation

Prompt engineering techniques
  Prompt engineering
  Being clear and direct
  Being specific
  Structure with XML tags
  Providing examples
  Quiz on prompt engineering techniques

Tool use with Claude
  Introducing tool use
  Project overview
  Tool functions
  Tool schemas
  Handling message blocks
  Sending tool results
  Multi-turn conversations with tools
  Implementing multiple turns
  Using multiple tools
  The batch tool
  Tools for structured data
  The text edit tool
  The web search tool
  Quiz on tool use with Claude

Retrieval Augmented Generation
  Introducing Retrieval Augmented Generation
  Text chunking strategies
  Text embeddings
  The full RAG flow
  Implementing the RAG flow
  BM25 lexical search
  A Multi-index RAG pipeline
  Reranking results
  Contextual retrieval
  Quiz on Retrieval Augmented Generation

Features of Claude
  Extended thinking
  Image support
  Citations
  Prompt caching
  Rules of prompt caching
  Prompt caching in action
  Quiz on features of Claude

Model Context Protocol
  Introducing MCP
  MCP clients
  Project setup
  Defining tools with MCP
  The server inspector
  Implementing a client
  Defining resources
  Accessing resources
  Defining prompts
  Prompts in the client
  MCP review
  Quiz on Model Context Protocol

Agents and workflows
  Agents and workflows
  Parallelization workflows
  Chaining workflows
  Routing workflows
  Agents and tools
  Environment inspection
  Workflows vs agents
  Quiz on agents and workflows

Final assessment
  Final assessment quiz

Completion badge