Claude Academy
Quiz 6 of 9 · Claude on Google Cloud
Quiz on features of Claude
Quiz 6 · 5 min
Answer these questions for Claude Haiku 4.5, the model this course uses.

Accessing Claude with the API
  Accessing the API
  Vertex AI setup
  Making a request
  Multi-turn conversations
  System prompts
  Temperature
  Response streaming
  Controlling model output
  Structured data
  Quiz on accessing Claude with the API

Prompt evaluation
  Prompt evaluation
  A typical eval workflow
  Generating test datasets
  Running the eval
  Model-based grading
  Code-based grading
  Quiz on prompt evaluation

Prompt engineering techniques
  Prompt engineering
  Being clear and direct
  Being specific
  Structure with XML tags
  Providing examples
  Quiz on prompt engineering techniques

Tool use with Claude
  Introducing tool use
  Project overview
  Tool functions
  Tool schemas
  Handling message blocks
  Sending tool results
  Multi-turn conversations with tools
  Implementing multiple turns
  Using multiple tools
  The batch tool
  Tools for structured data
  The text edit tool
  The web search tool
  Quiz on tool use with Claude

Retrieval Augmented Generation
  Introducing Retrieval Augmented Generation
  Text chunking strategies
  Text embeddings
  The full RAG flow
  Implementing the RAG flow
  BM25 lexical search
  A multi-index RAG pipeline
  Reranking results
  Contextual retrieval
  Quiz on Retrieval Augmented Generation

Features of Claude
  Extended thinking
  Image support
  Citations
  Prompt caching
  Rules of prompt caching
  Prompt caching in action
  Quiz on features of Claude

Model Context Protocol
  Introducing MCP
  MCP clients
  Project setup
  Defining tools with MCP
  The server inspector
  Implementing a client
  Defining resources
  Accessing resources
  Defining prompts
  Prompts in the client
  MCP review
  Quiz on Model Context Protocol

Agents and workflows
  Agents and workflows
  Parallelization workflows
  Chaining workflows
  Routing workflows
  Agents and tools
  Environment inspection
  Workflows vs. agents
  Quiz on agents and workflows

Final assessment
  Final assessment quiz