Claude Academy
Quiz 7 of 9 · Claude with Google Cloud's Vertex AI
Quiz on Model Context Protocol
Quiz 7 · 5 min
Previous lesson: MCP review
Next lesson: Agents and workflows
Accessing Claude with the API
  Accessing the API
  Vertex AI setup
  Making a request
  Multi-turn conversations
  System prompts
  Temperature
  Response streaming
  Controlling model output
  Structured data
  Quiz on accessing Claude with the API

Prompt evaluation
  Prompt evaluation
  A typical eval workflow
  Generating test datasets
  Running the eval
  Model-based grading
  Code-based grading
  Quiz on prompt evaluation

Prompt engineering techniques
  Prompt engineering
  Being clear and direct
  Being specific
  Structure with XML tags
  Providing examples
  Quiz on prompt engineering techniques

Tool use with Claude
  Introducing tool use
  Project overview
  Tool functions
  Tool schemas
  Handling message blocks
  Sending tool results
  Multi-turn conversations with tools
  Implementing multiple turns
  Using multiple tools
  The batch tool
  Tools for structured data
  The text edit tool
  The web search tool
  Quiz on tool use with Claude

Retrieval Augmented Generation
  Introducing Retrieval Augmented Generation
  Text chunking strategies
  Text embeddings
  The full RAG flow
  Implementing the RAG flow
  BM25 lexical search
  A multi-index RAG pipeline
  Reranking results
  Contextual retrieval
  Quiz on Retrieval Augmented Generation

Features of Claude
  Extended thinking
  Image support
  Citations
  Prompt caching
  Rules of prompt caching
  Prompt caching in action
  Quiz on features of Claude

Model Context Protocol
  Introducing MCP
  MCP clients
  Project setup
  Defining tools with MCP
  The server inspector
  Implementing a client
  Defining resources
  Accessing resources
  Defining prompts
  Prompts in the client
  MCP review
  Quiz on Model Context Protocol

Agents and workflows
  Agents and workflows
  Parallelization workflows
  Chaining workflows
  Routing workflows
  Agents and tools
  Environment inspection
  Workflows vs. agents
  Quiz on agents and workflows

Final assessment
  Final assessment quiz

Completion badge