Claude Academy
Quiz 3 of 9 · Claude on Google Cloud
Quiz on prompt engineering techniques
Quiz 3 · 5 min
Accessing Claude with the API
  Accessing the API
  Vertex AI Setup
  Making a request
  Multi-turn conversations
  System prompts
  Temperature
  Response streaming
  Controlling model output
  Structured data
  Quiz on accessing Claude with the API

Prompt evaluation
  Prompt evaluation
  A typical eval workflow
  Generating test datasets
  Running the eval
  Model based grading
  Code based grading
  Quiz on prompt evaluation

Prompt engineering techniques
  Prompt engineering
  Being clear and direct
  Being specific
  Structure with XML tags
  Providing examples
  Quiz on prompt engineering techniques

Tool use with Claude
  Introducing tool use
  Project overview
  Tool functions
  Tool schemas
  Handling message blocks
  Sending tool results
  Multi-turn conversations with tools
  Implementing multiple turns
  Using multiple tools
  The batch tool
  Tools for structured data
  The text edit tool
  The web search tool
  Quiz on tool use with Claude

Retrieval Augmented Generation
  Introducing Retrieval Augmented Generation
  Text chunking strategies
  Text embeddings
  The full RAG flow
  Implementing the RAG flow
  BM25 lexical search
  A Multi-index RAG pipeline
  Reranking results
  Contextual retrieval
  Quiz on Retrieval Augmented Generation

Features of Claude
  Extended thinking
  Image support
  Citations
  Prompt caching
  Rules of prompt caching
  Prompt caching in action
  Quiz on features of Claude

Model Context Protocol
  Introducing MCP
  MCP clients
  Project setup
  Defining tools with MCP
  The server inspector
  Implementing a client
  Defining resources
  Accessing resources
  Defining prompts
  Prompts in the client
  MCP review
  Quiz on Model Context Protocol

Agents and workflows
  Agents and workflows
  Parallelization workflows
  Chaining workflows
  Routing workflows
  Agents and tools
  Environment inspection
  Workflows vs agents
  Quiz on agents and workflows

Final assessment
  Final assessment quiz

Completion badge