Claude Academy
Quiz 2 of 9 · Claude with Google Cloud's Vertex AI
Quiz on prompt evaluation
Quiz 2 · 3 min

Accessing Claude with the API
  Accessing the API
  Vertex AI Setup
  Making a request
  Multi-turn conversations
  System prompts
  Temperature
  Response streaming
  Controlling model output
  Structured data
  Quiz on accessing Claude with the API

Prompt evaluation
  Prompt evaluation
  A typical eval workflow
  Generating test datasets
  Running the eval
  Model based grading
  Code based grading
  Quiz on prompt evaluation

Prompt engineering techniques
  Prompt engineering
  Being clear and direct
  Being specific
  Structure with XML tags
  Providing examples
  Quiz on prompt engineering techniques

Tool use with Claude
  Introducing tool use
  Project overview
  Tool functions
  Tool schemas
  Handling message blocks
  Sending tool results
  Multi-turn conversations with tools
  Implementing multiple turns
  Using multiple tools
  The batch tool
  Tools for structured data
  The text edit tool
  The web search tool
  Quiz on tool use with Claude

Retrieval Augmented Generation
  Introducing Retrieval Augmented Generation
  Text chunking strategies
  Text embeddings
  The full RAG flow
  Implementing the RAG flow
  BM25 lexical search
  A Multi-index RAG pipeline
  Reranking results
  Contextual retrieval
  Quiz on Retrieval Augmented Generation

Features of Claude
  Extended thinking
  Image support
  Citations
  Prompt caching
  Rules of prompt caching
  Prompt caching in action
  Quiz on features of Claude

Model Context Protocol
  Introducing MCP
  MCP clients
  Project setup
  Defining tools with MCP
  The server inspector
  Implementing a client
  Defining resources
  Accessing resources
  Defining prompts
  Prompts in the client
  MCP review
  Quiz on Model Context Protocol

Agents and workflows
  Agents and workflows
  Parallelization workflows
  Chaining workflows
  Routing workflows
  Agents and tools
  Environment inspection
  Workflows vs agents
  Quiz on agents and workflows

Final assessment
  Final assessment quiz