Claude Academy
Quiz 5 of 9 · Claude with Google Cloud's Vertex AI
Quiz on Retrieval Augmented Generation
Quiz 5 · 6 min
Previous lesson: Contextual retrieval
Next lesson: Extended thinking
Accessing Claude with the API
Accessing the API
Vertex AI setup
Making a request
Multi-turn conversations
System prompts
Temperature
Response streaming
Controlling model output
Structured data
Quiz on accessing Claude with the API
Prompt evaluation
Prompt evaluation
A typical eval workflow
Generating test datasets
Running the eval
Model-based grading
Code-based grading
Quiz on prompt evaluation
Prompt engineering techniques
Prompt engineering
Being clear and direct
Being specific
Structure with XML tags
Providing examples
Quiz on prompt engineering techniques
Tool use with Claude
Introducing tool use
Project overview
Tool functions
Tool schemas
Handling message blocks
Sending tool results
Multi-turn conversations with tools
Implementing multiple turns
Using multiple tools
The batch tool
Tools for structured data
The text edit tool
The web search tool
Quiz on tool use with Claude
Retrieval Augmented Generation
Introducing Retrieval Augmented Generation
Text chunking strategies
Text embeddings
The full RAG flow
Implementing the RAG flow
BM25 lexical search
A multi-index RAG pipeline
Reranking results
Contextual retrieval
Quiz on Retrieval Augmented Generation
Features of Claude
Extended thinking
Image support
Citations
Prompt caching
Rules of prompt caching
Prompt caching in action
Quiz on features of Claude
Model Context Protocol
Introducing MCP
MCP clients
Project setup
Defining tools with MCP
The server inspector
Implementing a client
Defining resources
Accessing resources
Defining prompts
Prompts in the client
MCP review
Quiz on Model Context Protocol
Agents and workflows
Agents and workflows
Parallelization workflows
Chaining workflows
Routing workflows
Agents and tools
Environment inspection
Workflows vs agents
Quiz on agents and workflows
Final assessment
Final assessment quiz
Completion badge