Claude Academy
Quiz 4 of 9 · Claude with Google Cloud's Vertex AI
Quiz on tool use with Claude
Quiz 4 · 5 min
Previous lesson: The web search tool
Next lesson: Introducing Retrieval Augmented Generation

Accessing Claude with the API
  Accessing the API
  Vertex AI Setup
  Making a request
  Multi-turn conversations
  System prompts
  Temperature
  Response streaming
  Controlling model output
  Structured data
  Quiz on accessing Claude with the API

Prompt evaluation
  Prompt evaluation
  A typical eval workflow
  Generating test datasets
  Running the eval
  Model based grading
  Code based grading
  Quiz on prompt evaluation

Prompt engineering techniques
  Prompt engineering
  Being clear and direct
  Being specific
  Structure with XML tags
  Providing examples
  Quiz on prompt engineering techniques

Tool use with Claude
  Introducing tool use
  Project overview
  Tool functions
  Tool schemas
  Handling message blocks
  Sending tool results
  Multi-turn conversations with tools
  Implementing multiple turns
  Using multiple tools
  The batch tool
  Tools for structured data
  The text edit tool
  The web search tool
  Quiz on tool use with Claude

Retrieval Augmented Generation
  Introducing Retrieval Augmented Generation
  Text chunking strategies
  Text embeddings
  The full RAG flow
  Implementing the RAG flow
  BM25 lexical search
  A Multi-index RAG pipeline
  Reranking results
  Contextual retrieval
  Quiz on Retrieval Augmented Generation

Features of Claude
  Extended thinking
  Image support
  Citations
  Prompt caching
  Rules of prompt caching
  Prompt caching in action
  Quiz on features of Claude

Model Context Protocol
  Introducing MCP
  MCP clients
  Project setup
  Defining tools with MCP
  The server inspector
  Implementing a client
  Defining resources
  Accessing resources
  Defining prompts
  Prompts in the client
  MCP review
  Quiz on Model Context Protocol

Agents and workflows
  Agents and workflows
  Parallelization workflows
  Chaining workflows
  Routing workflows
  Agents and tools
  Environment inspection
  Workflows vs agents
  Quiz on agents and workflows

Final assessment
  Final assessment quiz

Completion badge