The hybrid retrieval approach we've built works well, but it still has some rough edges. When we search for "what did the eng team do with INC-2023-Q4-011?", we'd expect the Software Engineering section to rank higher since it specifically mentions the engineering team and the incident. However, the Cybersecurity section still comes first.
This is where re-ranking comes in: a post-processing step that reorders the retrieved results and can significantly improve retrieval accuracy.
How Re-ranking Works
Re-ranking adds an extra step after your hybrid search. Instead of returning the merged results from your vector and BM25 indexes directly, you pass them to an LLM, which reorders them by how well each one answers the user's question.

The process is straightforward:
- Run your existing hybrid search (vector + BM25)
- Merge the results as before
- Send the merged results to Claude with a re-ranking prompt
- Get back a reordered list of the most relevant documents
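The four steps above can be sketched as a single function. This is a minimal sketch, not the exact retriever code: the names `merge_results`, `search_with_rerank`, `vector_search`, and `bm25_search` are hypothetical, and reciprocal rank fusion with a constant of 60 is assumed as a stand-in for whatever merge step you already use. It also assumes each document is a dict with `id` and `content` keys.

```python
def merge_results(*ranked_lists, rrf_k=60):
    """Hypothetical merge step: reciprocal rank fusion (an assumption)."""
    scores, by_id = {}, {}
    for ranked in ranked_lists:
        for rank, doc in enumerate(ranked, start=1):
            by_id[doc["id"]] = doc
            # Documents near the top of either list collect a larger score
            scores[doc["id"]] = scores.get(doc["id"], 0.0) + 1.0 / (rrf_k + rank)
    ordered_ids = sorted(scores, key=scores.get, reverse=True)
    return [by_id[doc_id] for doc_id in ordered_ids]


def search_with_rerank(query_text, k, vector_search, bm25_search, reranker_fn):
    """Hypothetical pipeline; each search callable returns a ranked list of docs."""
    # Steps 1 and 2: run both searches and merge their results
    merged = merge_results(vector_search(query_text), bm25_search(query_text))
    # Step 3: the re-ranker (a Claude call in practice) returns ordered IDs
    ranked_ids = reranker_fn(merged, query_text, k)
    # Step 4: turn the ordered IDs back into documents
    by_id = {doc["id"]: doc for doc in merged}
    return [by_id[doc_id] for doc_id in ranked_ids]
```

Passing the re-ranker in as a function keeps the search code unchanged, and lets you swap in a stub while testing.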
The Re-ranking Prompt
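The prompt structure is simple but effective. You give Claude the user's question and all the candidate documents, then ask it to return the most relevant ones in order of decreasing relevance. The placeholders {k}, {query_text}, and {joined_docs} are filled in at query time with the number of results you want, the user's question, and the candidate documents.
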
You are about to be given a set of documents, along with an id of each.
Your task is to select the {k} most relevant documents to answer the user's question.
Here is the user's question:
<question>
{query_text}
</question>
Here are the documents to select from:
<documents>
{joined_docs}
</documents>
Respond in the following format:
```json
{
"document_ids": str[] # List document ids, {k} elements long, sorted in order of decreasing relevance
}
```

Efficiency Considerations
A key optimization is using document IDs instead of asking Claude to return full text chunks. If you asked Claude to return the complete text of each relevant document, you'd waste time waiting for it to copy large amounts of text.

Instead, assign each text chunk a unique ID ahead of time, then ask Claude to return just those IDs in the preferred order. This makes the re-ranking process much faster while still giving you the reordered results you need.
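One way to handle the ID round trip is sketched here. The helper names `assign_ids` and `resolve_ids` and the `doc-N` ID format are hypothetical; the only detail taken from the prompt is the `document_ids` key. The sketch assumes the reply contains a single JSON object, possibly surrounded by a code fence or other text.

```python
import json


def assign_ids(chunks):
    """Hypothetical helper: give every chunk a short ID ("doc-N" is an assumed format)."""
    return [{"id": f"doc-{i}", "content": chunk} for i, chunk in enumerate(chunks)]


def resolve_ids(reply, docs, k):
    """Hypothetical helper: map the IDs in Claude's reply back to documents."""
    # Keep only the text between the first "{" and the last "}"
    payload = json.loads(reply[reply.index("{") : reply.rindex("}") + 1])
    remaining = {doc["id"]: doc for doc in docs}
    ordered = []
    for doc_id in payload["document_ids"]:
        # pop() returns None for unknown IDs and for IDs already used
        doc = remaining.pop(doc_id, None)
        if doc is not None:
            ordered.append(doc)
    return ordered[:k]
```

Skipping unknown or repeated IDs means one bad entry in the returned list does not break the whole search.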
Implementation
The re-ranker function gets called automatically after your initial hybrid search completes. Here's the basic structure:
def reranker_fn(docs, query_text, k):
joined_docs = "\n".join([
f"""
<document>
<document_id>{doc["id"]}</document_id>
<document_content>{doc["content"]}</document_content>
</document>
"""
for doc in docs
])
# Build prompt with user question and documents
# Send to Claude with JSON response format
# Parse and return reordered document IDsYou can integrate this into your retriever by passing the re-ranker function as a parameter:
retriever = Retriever(bm25_index, vector_index, reranker_fn=reranker_fn)

Results
The re-ranking approach shows clear improvements. When testing the query "what did the eng team do with INC-2023-Q4-011?", the Software Engineering section now correctly appears first, ahead of the Cybersecurity section. Claude successfully identified that the user was specifically asking about the engineering team's involvement with the incident.
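To run the same kind of check on your own queries, you can compare where the expected document lands before and after re-ranking. This is a small sketch: `rank_of`, `compare_rankings`, and `target_id` are hypothetical names, and it assumes the re-ranker returns an ordered list of document IDs.

```python
def rank_of(ids, target_id):
    """Hypothetical helper: 1-based position of target_id, or None if absent."""
    return ids.index(target_id) + 1 if target_id in ids else None


def compare_rankings(docs, query_text, k, reranker_fn, target_id):
    """Hypothetical helper: return (rank before, rank after) for one expected document."""
    # docs is the merged hybrid search output, already in its original order
    before_ids = [doc["id"] for doc in docs][:k]
    after_ids = reranker_fn(docs, query_text, k)
    return rank_of(before_ids, target_id), rank_of(after_ids, target_id)
```

Running this over a handful of queries where you already know the right section gives a better picture than a single example.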
Trade-offs
Re-ranking comes with trade-offs to consider:
- Increased latency: You now need to wait for an additional LLM call to complete
- Improved accuracy: The LLM can understand context and intent better than pure similarity scores
- Cost considerations: Each search now requires an LLM API call
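Since latency and cost generally grow with the amount of text sent to the LLM, it can help to measure the extra call and cap how many candidates it receives. The wrapper below is a rough sketch; `with_budget` and `max_candidates` are hypothetical names, and the default of 20 is an arbitrary assumption to tune for your data.

```python
import time


def with_budget(reranker_fn, max_candidates=20):
    """Hypothetical wrapper; the default cap of 20 is an assumption."""
    timings = []

    def wrapped(docs, query_text, k):
        # Send only the top merged results, but never fewer than k
        candidates = docs[: max(max_candidates, k)]
        start = time.perf_counter()
        ranked_ids = reranker_fn(candidates, query_text, k)
        # Record the seconds spent in the re-ranking call
        timings.append(time.perf_counter() - start)
        return ranked_ids

    return wrapped, timings
```

The wrapped function keeps the same signature, so it can be passed as `reranker_fn`. The catch is that a relevant document ranked below the cap never reaches the re-ranker.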
For many applications, the accuracy improvement justifies the additional latency and cost, especially when precise retrieval is critical for your use case.