Chat applications built on Claude face a significant user experience challenge: a response can take 10-30 seconds to generate, leaving users staring at a loading spinner. The solution is response streaming, which shows text chunk by chunk as Claude generates it, so the application feels much more responsive.

[Figure: The chat app sends "What is quantum computing?" to our server, which relays it to Claude and gets an assistant message back.]

The Problem with Standard Responses

In a typical chat setup, your server sends a user message to Claude and waits for the complete response before sending anything back to the client. Until the last word has been generated, users get no feedback that anything is happening.

[Figure: Our server passes "What is quantum computing?" to Claude, which can take 10-30s, while the app's AI reply shows three dots.]

How Streaming Works

With streaming enabled, Claude first sends an initial response indicating that it has received your request and is starting to generate text. A series of events follows over the same connection, and the text events each carry a small piece of the overall response.

[Figure: Claude replies to "What is quantum computing?" with an initial response, then the events "Quantum", "computing" and "is".]

Your server can forward these text chunks to your client application as they arrive, so users see the response build up piece by piece. All of these events belong to a single request to Claude.
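A minimal sketch of the difference in delivery, with no API call involved. TIMELINE, its timings, and both function names are made-up assumptions; the point is only to compare when the user first sees text.

```python
# Hypothetical timeline: (seconds since the request was sent, text chunk).
# The timings are invented for illustration, not measured.
TIMELINE = [(1, "Quantum"), (5, " computing"), (10, " is")]


def blocking(timeline):
    """Deliver one payload, and only once the last chunk exists."""
    finished_at = timeline[-1][0]
    yield finished_at, "".join(text for _, text in timeline)


def streaming(timeline):
    """Deliver each chunk at the moment it is produced."""
    yield from timeline


first_blocking = next(blocking(TIMELINE))[0]
first_streaming = next(streaming(TIMELINE))[0]
print(first_blocking, first_streaming)  # 10 1
```

In this sketch both modes finish at the same time and deliver the same text. Streaming only shortens the wait for the first visible chunk.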

Understanding Stream Events

When you enable streaming, Claude sends back several types of events:

  • MessageStart - A new message is being sent
  • ContentBlockStart - Start of a new block containing text, tool use, or other content
  • ContentBlockDelta - Chunks of the actual generated text
  • ContentBlockStop - The current content block has been completed
  • MessageDelta - The current message is complete
  • MessageStop - End of information about the current message

[Figure: The stream event types listed above arriving in order from Claude, with ContentBlockDelta repeated three times.]

The ContentBlockDelta events carry the generated text that you'll want to display to users.
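On the wire, these events arrive as Server-Sent Events with snake_case names such as content_block_delta. The sketch below pulls the text out of a hand-written sample stream. RAW_STREAM is an assumption with trimmed payloads (real events carry more fields), and parse_events is a hypothetical helper, not the SDK's parser.

```python
import json

# Assumed sample: payloads are trimmed to the fields used below.
RAW_STREAM = """\
event: message_start
data: {"type": "message_start"}

event: content_block_start
data: {"type": "content_block_start", "index": 0}

event: content_block_delta
data: {"type": "content_block_delta", "delta": {"type": "text_delta", "text": "Quantum"}}

event: content_block_delta
data: {"type": "content_block_delta", "delta": {"type": "text_delta", "text": " computing"}}

event: content_block_stop
data: {"type": "content_block_stop", "index": 0}

event: message_delta
data: {"type": "message_delta", "delta": {"stop_reason": "end_turn"}}

event: message_stop
data: {"type": "message_stop"}
"""


def parse_events(raw):
    """Hypothetical helper: decode each data line, assuming one per event."""
    for line in raw.splitlines():
        if line.startswith("data:"):
            yield json.loads(line[len("data:"):])


events = list(parse_events(RAW_STREAM))
# Join the text carried by the delta events, in arrival order.
text = "".join(
    e["delta"]["text"] for e in events if e["type"] == "content_block_delta"
)
print(text)  # Quantum computing
```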

Basic Streaming Implementation

To enable streaming, add stream=True to your messages.create call:

python
messages = []
add_user_message(messages, "Write a 1 sentence description of a fake database")

stream = client.messages.create(
    model=model,
    max_tokens=1000,
    messages=messages,
    stream=True
)

for event in stream:
    print(event)

[Figure: Notebook output for the streaming code above, starting with a RawMessageStartEvent and then a RawContentBlockStartEvent.]
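Raw events are verbose when printed whole. One way to inspect them is to branch on each event's type attribute, as in this sketch. The describe function is hypothetical, and sample_events are hand-built stand-ins for the SDK's event objects with made-up values, so the code runs without an API key.

```python
from types import SimpleNamespace as NS


def describe(event):
    """Hypothetical helper: summarize one stream event on a single line."""
    if event.type == "content_block_start":
        return f"block {event.index} started ({event.content_block.type})"
    if event.type == "content_block_delta" and event.delta.type == "text_delta":
        return f"block {event.index} text: {event.delta.text!r}"
    if event.type == "message_delta":
        return f"stop: {event.delta.stop_reason}, tokens: {event.usage.output_tokens}"
    return event.type  # Fall back to the bare name for any other event


# Assumed stand-ins for SDK events; the values are invented.
sample_events = [
    NS(type="message_start"),
    NS(type="content_block_start", index=0, content_block=NS(type="text")),
    NS(type="content_block_delta", index=0, delta=NS(type="text_delta", text="Hi")),
    NS(type="content_block_stop", index=0),
    NS(type="message_delta", delta=NS(stop_reason="end_turn"), usage=NS(output_tokens=3)),
    NS(type="message_stop"),
]

lines = [describe(event) for event in sample_events]
print("\n".join(lines))
```

With a live stream, you would call print(describe(event)) inside the loop in place of print(event).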

Simplified Text Streaming

Rather than manually parsing events, you can use the SDK's simplified streaming interface that extracts just the text content:

python
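# The with block closes the stream's connection when it exits
with client.messages.stream(
    model=model,
    max_tokens=1000,
    messages=messages
) as stream:
    for text in stream.text_stream:
        print(text, end="", flush=True)  # Flush so each chunk appears immediately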

The text_stream iterator filters out everything except the generated text, which is usually all you need to display a response to users.
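Conceptually, that filtering can be sketched as a small generator. This is an approximation of the behavior rather than the SDK's source: text_only is a hypothetical name, and mixed_events are hand-built stand-ins that include a tool-input delta (input_json_delta) to show what gets dropped.

```python
from types import SimpleNamespace as NS


def text_only(events):
    """Hypothetical filter: yield text chunks and skip every other event."""
    for event in events:
        if event.type == "content_block_delta" and event.delta.type == "text_delta":
            yield event.delta.text


# Assumed stand-ins for SDK events, mixing text with tool-input JSON.
mixed_events = [
    NS(type="message_start"),
    NS(type="content_block_delta", delta=NS(type="text_delta", text="Checking")),
    NS(type="content_block_delta", delta=NS(type="text_delta", text=" now")),
    NS(type="content_block_delta", delta=NS(type="input_json_delta", partial_json='{"q":')),
    NS(type="message_stop"),
]

chunks = list(text_only(mixed_events))
print(chunks)  # ['Checking', ' now']
```

Checking the delta's own type matters because not every ContentBlockDelta carries text.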

Getting the Final Message

Streaming improves the user experience, but you often also need the complete message for storage or further processing. Once the text has finished streaming, call get_final_message to get the assembled message:

python
with client.messages.stream(
    model=model,
    max_tokens=1000,
    messages=messages
) as stream:
    for text in stream.text_stream:
        pass  # In a real application, send each chunk to the client here

    # The complete message object, assembled from all streamed events
    final_message = stream.get_final_message()

A single request now gives you both incremental text for the user and the complete message object for database storage or conversation history.
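A sketch of one full chat turn that streams text out and then records the reply in the history. The names chat_turn, send, fake_stream, and fake_client are assumptions introduced here; the fake client imitates only the calls used in this lesson so the example runs offline.

```python
from contextlib import contextmanager
from types import SimpleNamespace as NS


def chat_turn(client, model, messages, user_text, send):
    """Hypothetical helper: stream one reply, then store it in the history."""
    messages.append({"role": "user", "content": user_text})
    with client.messages.stream(
        model=model, max_tokens=1000, messages=messages
    ) as stream:
        for text in stream.text_stream:
            send(text)  # Forward each chunk as it arrives
        final_message = stream.get_final_message()

    # Keep only the text blocks of the final message for the history entry.
    reply = "".join(b.text for b in final_message.content if b.type == "text")
    messages.append({"role": "assistant", "content": reply})
    return final_message


# Assumed offline stand-in for client.messages.stream; ignores its arguments.
@contextmanager
def fake_stream(**kwargs):
    chunks = ["Quantum", " computing", " is"]
    final = NS(content=[NS(type="text", text="".join(chunks))])
    yield NS(text_stream=iter(chunks), get_final_message=lambda: final)


fake_client = NS(messages=NS(stream=fake_stream))
history, sent = [], []
chat_turn(fake_client, "any-model", history, "What is quantum computing?", sent.append)
print(history[-1]["content"])  # Quantum computing is
```

Storing the reply from the final message, rather than from the forwarded chunks, keeps the history independent of how the text was split.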

Practical Considerations

Each text chunk in the stream can contain multiple words or even complete sentences - you're not guaranteed to receive exactly one word per event. The chunk size depends on how quickly Claude generates each portion of text.
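If your interface needs whole words, one option is to buffer the chunks and re-split them yourself. This is a minimal sketch: whole_words is a hypothetical helper, the sample chunks are invented, and it assumes words are separated by spaces.

```python
def whole_words(chunks):
    """Hypothetical helper: regroup arbitrary chunks into space-separated words."""
    buffer = ""
    for chunk in chunks:
        buffer += chunk
        parts = buffer.split(" ")
        buffer = parts.pop()  # The last piece may be an unfinished word
        yield from (part for part in parts if part)
    if buffer:
        yield buffer  # Emit whatever remains once the stream ends


# Invented chunks with uneven boundaries.
sample = ["Quan", "tum comp", "uting is a", " field."]
words = list(whole_words(sample))
print(words)  # ['Quantum', 'computing', 'is', 'a', 'field.']
```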

In production applications, you'll typically forward these text chunks to your client as soon as they arrive, using WebSockets or Server-Sent Events. Users see responses appear in real time, while your server keeps the complete conversation history.
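For the Server-Sent Events option, a framework-agnostic sketch of the framing step might look like this. The to_sse function, the {"text": ...} payload shape, and the closing done event are assumptions chosen for illustration, not a format that Claude or the SDK requires.

```python
import json


def to_sse(chunks):
    """Hypothetical helper: wrap each text chunk in a Server-Sent Events frame."""
    for chunk in chunks:
        # JSON escapes newlines, which would otherwise break the SSE framing.
        payload = json.dumps({"text": chunk})
        yield f"data: {payload}\n\n"  # A blank line ends each event
    # Assumed convention: a final event tells the client to stop listening.
    yield "event: done\ndata: {}\n\n"


frames = list(to_sse(["Hello", "\nworld"]))
print("".join(frames), end="")
```

In a server, you would pass stream.text_stream to to_sse and return the frames as a streaming HTTP response with the content type text/event-stream.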