When building AI applications, you'll often need different approaches for different types of user requests. A routing workflow solves this by categorizing user input first, then directing it to specialized processing pipelines.

The Problem with One-Size-Fits-All Prompts

Consider a social media marketing tool that generates video scripts from user topics. If someone enters "programming" versus "surfing", you'd want very different outputs:

  • Programming topic - Educational script with clear definitions, examples, and structured explanations
  • Surfing topic - Entertainment-focused script with engaging hooks and trendy language, not technical definitions

[Figure: Video scripts for the topics Programming and Surfing, each in five timed segments from 0-3 to 25-35 seconds.]

Using the same generic prompt for both topics would produce mediocre scripts that match neither topic's natural style.

Setting Up Content Categories

Start by defining the different types of content your application might need to handle. For video scripts, you might use categories like:

  • Entertainment
  • Educational
  • Comedy
  • Personal vlog
  • Reviews
  • Storytelling

[Figure: Table giving a script generation prompt for each of the six video genres, including comedy, reviews, and storytelling.]
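
One way to keep the category names consistent across your application is to define them in a single place. Here is a minimal sketch, assuming a Python application; the Category class and its member names are hypothetical, while the labels come from the list of genres.

```python
from enum import Enum


class Category(Enum):
    """Hypothetical enum holding the six video script categories."""

    ENTERTAINMENT = "Entertainment"
    EDUCATIONAL = "Educational"
    COMEDY = "Comedy"
    PERSONAL_VLOG = "Personal vlog"
    REVIEWS = "Reviews"
    STORYTELLING = "Storytelling"


# Human-readable labels, in definition order, for use in prompts.
CATEGORY_LABELS = [category.value for category in Category]

# Looking up a member by its label converts text into a known category.
print(Category("Personal vlog").name)  # PERSONAL_VLOG
```

An unknown label such as Category("Cooking") raises a ValueError, so an unexpected category fails loudly instead of slipping through.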

Creating Specialized Prompts

For each category, write a specific prompt that captures the right tone and approach. Here's what the educational prompt might look like:

Develop a clear, engaging script about [TOPIC] that transforms complex information into digestible insights using relatable examples and thought-provoking questions.

Compare that to an entertainment prompt:

Write a high-energy, culturally relevant script about [TOPIC] using trendy language and engaging hooks that balance entertainment value with insider insights.
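
These two prompts can be stored as templates keyed by category, with [TOPIC] filled in at request time. The sketch below assumes a plain dictionary is enough; the names PROMPTS and build_script_prompt are hypothetical.

```python
# Hypothetical mapping from category label to prompt template.
PROMPTS = {
    "Educational": (
        "Develop a clear, engaging script about [TOPIC] that transforms "
        "complex information into digestible insights using relatable "
        "examples and thought-provoking questions."
    ),
    "Entertainment": (
        "Write a high-energy, culturally relevant script about [TOPIC] "
        "using trendy language and engaging hooks that balance "
        "entertainment value with insider insights."
    ),
}


def build_script_prompt(category: str, topic: str) -> str:
    """Hypothetical helper: substitute the topic into a category's template."""
    return PROMPTS[category].replace("[TOPIC]", topic)


print(build_script_prompt("Entertainment", "surfing"))
```

The remaining four categories would each get their own entry in the dictionary.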

The Two-Step Process

For the video script tool, the routing workflow uses two separate calls to Claude:

Step 1: Categorization

Send the user's topic to Claude with a categorization prompt asking it to assign the topic to one of your categories.

[Figure: User message asking Claude to categorize the video topic "Python functions", and the assistant message reply "Educational".]

For example, "Python functions" would likely be categorized as "Educational".
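
A minimal sketch of this step might look like the code below. The prompt wording, the categorize function, and the chat parameter (any function that sends a prompt to Claude and returns the reply text) are assumptions, and a canned reply stands in for a real API call.

```python
from typing import Callable

CATEGORIES = [
    "Entertainment", "Educational", "Comedy",
    "Personal vlog", "Reviews", "Storytelling",
]


def categorize(topic: str, chat: Callable[[str], str]) -> str:
    """Hypothetical step 1: ask the model for a label and validate the reply."""
    options = "\n".join(f"- {name}" for name in CATEGORIES)
    # Assumed prompt wording; adjust it for your own application.
    prompt = (
        f'Categorize the video topic "{topic}" as one of:\n{options}\n'
        "Reply with the category name only."
    )
    # Tolerate surrounding whitespace, quotes, periods, and different casing.
    reply = chat(prompt).strip(" \t\n.\"'").lower()
    for name in CATEGORIES:
        if reply == name.lower():
            return name
    raise ValueError(f"Unrecognized category: {reply!r}")


# Stand-in for Claude that always returns the same canned reply.
print(categorize("Python functions", lambda prompt: "educational.\n"))  # Educational
```

Validating the reply matters because the next step selects a prompt by this label. Raising an error is one choice; retrying or falling back to a default category would also work.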

Step 2: Specialized Processing

Based on Claude's categorization, use the appropriate specialized prompt to generate the actual content.

[Figure: Server sends Claude the educational prompt with Python functions as the topic, and Claude replies with a placeholder script.]
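
Chained together, the two calls can be sketched as follows. The shortened prompts, generate_script, and fake_chat are hypothetical; fake_chat records each prompt so you can see what would be sent to Claude.

```python
from typing import Callable

# Shortened, assumed templates for two of the categories.
PROMPTS = {
    "Educational": "Develop a clear, engaging script about [TOPIC].",
    "Entertainment": "Write a high-energy script about [TOPIC].",
}


def generate_script(topic: str, chat: Callable[[str], str]) -> str:
    """Hypothetical workflow: one call to categorize, one call to generate."""
    labels = ", ".join(PROMPTS)
    # Call 1: get the category label.
    category = chat(
        f'Categorize the video topic "{topic}" as one of: {labels}. '
        "Reply with the category name only."
    ).strip()
    # Call 2: send only the specialized prompt for that category.
    return chat(PROMPTS[category].replace("[TOPIC]", topic))


sent = []


def fake_chat(prompt: str) -> str:
    """Stand-in for Claude that logs prompts and returns canned replies."""
    sent.append(prompt)
    if prompt.startswith("Categorize"):
        return "Educational"
    return "(placeholder script)"


script = generate_script("Python functions", fake_chat)
print(len(sent))  # 2
print(sent[1])    # Develop a clear, engaging script about Python functions.
```

In this sketch the second call contains only the specialized prompt, so the categorization exchange does not carry over into script generation.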

Routing Workflow Architecture

The general pattern looks like this:

[Figure: Routing diagram in which a router sends user input to only one of three pipelines, each with its own workflow, prompt, tools, etc. The steps are described below.]

  1. User provides input
  2. Router (usually Claude) categorizes the request
  3. Input gets forwarded to exactly one specialized pipeline
  4. Each pipeline has its own workflow, prompts, or tools
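
These four steps can be sketched as a small dispatcher, assuming the router and each pipeline are ordinary functions. All names here are hypothetical, and a keyword check replaces Claude as the router so the example runs offline.

```python
from typing import Callable, Dict

Pipeline = Callable[[str], str]


def route(
    user_input: str,
    router: Callable[[str], str],
    pipelines: Dict[str, Pipeline],
) -> str:
    """Categorize the input, then forward it to exactly one pipeline."""
    category = router(user_input)
    return pipelines[category](user_input)


# Hypothetical pipelines; real ones could use their own prompts and tools.
def educational_pipeline(topic: str) -> str:
    return f"educational script about {topic}"


def entertainment_pipeline(topic: str) -> str:
    return f"entertainment script about {topic}"


def keyword_router(topic: str) -> str:
    """Offline stand-in for a Claude categorization call."""
    return "Educational" if "programming" in topic.lower() else "Entertainment"


PIPELINES = {
    "Educational": educational_pipeline,
    "Entertainment": entertainment_pipeline,
}

print(route("programming", keyword_router, PIPELINES))  # educational script about programming
print(route("surfing", keyword_router, PIPELINES))      # entertainment script about surfing
```

Because route only depends on the function signatures, you can swap the router or rework a pipeline's internals without changing the dispatch logic.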

Key Benefits

  • Better output quality - Each category gets prompts designed for that specific use case
  • Specialized tools - Different categories can use different APIs, databases, or processing steps
  • Scalable design - Easy to add new categories without affecting existing ones
  • Cost efficiency - Only run the processing that's actually needed
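
To illustrate the scalability point, one possible design is a registry from which the router's list of options is generated. The register decorator, router_prompt, and the pipelines below are hypothetical.

```python
from typing import Callable, Dict

PIPELINES: Dict[str, Callable[[str], str]] = {}


def register(category: str):
    """Hypothetical decorator that adds a pipeline under a category label."""
    def decorator(func: Callable[[str], str]) -> Callable[[str], str]:
        PIPELINES[category] = func
        return func
    return decorator


def router_prompt(topic: str) -> str:
    """Build an assumed categorization prompt from the registered labels."""
    return f'Categorize "{topic}" as one of: {", ".join(PIPELINES)}'


@register("Educational")
def educational(topic: str) -> str:
    return f"lesson on {topic}"


# Adding a category is one new function; existing code stays unchanged.
@register("Comedy")
def comedy(topic: str) -> str:
    return f"jokes about {topic}"


print(list(PIPELINES))  # ['Educational', 'Comedy']
```

If each pipeline makes a single call to Claude, a request costs two calls (one to route, one to generate) no matter how many categories are registered.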

When to Use Routing

Routing workflows work best when:

  • Your application handles distinctly different types of requests
  • Different request types need different processing approaches
  • You want to optimize for quality over simplicity
  • You can clearly define 3-10 meaningful categories

In these cases, the upfront complexity of building multiple specialized pipelines pays off: the results are significantly better than those of a single generic approach.