Rules of prompt caching

Lesson 47, 7 min

Prompt caching in Claude stores the computational work done on messages so that follow-up requests can reuse it. Requests that read cached content are both cheaper and faster to execute.

[Figure: Claude writes the work done on the prompt "Please summarize this" to the cache, then reads it on the follow-up request.]

The process follows a simple pattern: your initial request writes to the cache, and follow-up requests read from it. By default, the cache lives for 5 minutes, and that timer resets each time the cached content is reused. The feature only helps if you send the same content repeatedly within that window, but real applications do this all the time.
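Here's a toy model of that write-then-read pattern. It's a minimal sketch, not Claude's actual cache: the ToyPromptCache class and the timestamps are hypothetical, and it assumes each use of an entry restarts its 5-minute lifetime.

```python
class ToyPromptCache:
    """Hypothetical stand-in for the cache, for illustration only."""

    def __init__(self, ttl_seconds=5 * 60):
        self.ttl_seconds = ttl_seconds
        self.expires_at = {}  # prompt -> time at which its entry expires

    def process(self, prompt, now):
        """Return "read" if a live entry exists, otherwise "write"."""
        hit = now < self.expires_at.get(prompt, float("-inf"))
        # Assumption: both reads and writes restart the lifetime.
        self.expires_at[prompt] = now + self.ttl_seconds
        return "read" if hit else "write"


cache = ToyPromptCache()
# Send the same prompt at 0 s, 60 s, and 600 s.
results = [cache.process("Please summarize this", t) for t in (0, 60, 600)]
print(results)  # ['write', 'read', 'write']
```

The third request arrives more than 5 minutes after the last use, so the work has to be done and written again.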

Cache Breakpoints

Work done on messages is not cached automatically. We have to manually add a 'cache breakpoint' to a block. Work done for everything up to and including that block is cached, and follow-up requests can use the cache only if their content up to and including the breakpoint is identical.

[Figure: A user message text block holding a long prompt, with its "cache_control" of type "ephemeral" labeled as the cache breakpoint.]
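The "identical content" rule can be sketched with a small simulation. The helper names and block texts are hypothetical, and each block is simplified to a (text, has_breakpoint) pair.

```python
def cacheable_prefix(blocks):
    """Hypothetical helper: texts up to and including the last breakpoint."""
    marked = [i for i, (_, has_breakpoint) in enumerate(blocks) if has_breakpoint]
    if not marked:
        return []  # no breakpoint, so nothing is cached
    return [text for text, _ in blocks[: marked[-1] + 1]]


def is_cache_hit(earlier, later):
    """Hypothetical helper: True if both requests share a non-empty prefix."""
    prefix = cacheable_prefix(earlier)
    return bool(prefix) and prefix == cacheable_prefix(later)


first = [("LONG DOCUMENT", True), ("Summarize it.", False)]
changed_after = [("LONG DOCUMENT", True), ("List its key dates.", False)]
changed_before = [("LONG DOCUMENT.", True), ("Summarize it.", False)]

print(is_cache_hit(first, changed_after))   # True
print(is_cache_hit(first, changed_before))  # False
```

Changing content after the breakpoint is harmless, while a single extra character at or before it causes a miss.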

To add a cache breakpoint, you must write the message content in longhand form (a list of blocks) instead of shorthand (a plain string), because "cache_control" is set on a block. Here's the difference:

python
# Shorthand - can't add cache breakpoints
user_message = {
  "role": "user",
  "content": "Hi there!"
}

# Longhand - required for cache breakpoints
user_message = {
  "role": "user",
  "content": [
    {
      "type": "text",
      "text": "Hi there!",
      "cache_control": {
        "type": "ephemeral"
      }
    }
  ]
}
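If your code already builds messages in shorthand, one option is to convert them only when you need a breakpoint. This is a minimal sketch; add_cache_breakpoint is a hypothetical helper, not part of the Anthropic SDK, and it assumes the content is a string or a non-empty list of blocks.

```python
import copy


def add_cache_breakpoint(message):
    """Hypothetical helper: return a longhand copy with its last block marked."""
    result = copy.deepcopy(message)  # leave the caller's message unchanged
    if isinstance(result["content"], str):
        # Expand shorthand into a list holding a single text block.
        result["content"] = [{"type": "text", "text": result["content"]}]
    result["content"][-1]["cache_control"] = {"type": "ephemeral"}
    return result


shorthand = {"role": "user", "content": "Hi there!"}
longhand = add_cache_breakpoint(shorthand)
print(longhand)
```

Working on a copy keeps old breakpoints from piling up in your stored conversation history.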

How Cache Breakpoints Work

A cache breakpoint covers content across multiple messages, including assistant messages. When you place a breakpoint, everything up to and including that block gets cached. Remember, content must be identical to use the cache!

[Figure: Work done in Claude for each of four text blocks, with the dotted breakpoint line after the first block and the Cache box empty.]

In a follow-up request, Claude reads the previously processed work from the cache instead of reprocessing it:

[Figure: Claude reads cached work for three blocks of a follow-up request whose last block, "Focus the summary on", has the breakpoint.]
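This multi-turn behavior can be modeled by moving the breakpoint to the newest message on each turn. It's a simplified sketch: the helpers and message texts are hypothetical, it counts blocks rather than tokens, and it assumes the longest previously cached prefix at or before the breakpoint is the one that gets read.

```python
def msg(role, text, mark=False):
    """Hypothetical helper: build a longhand message with one text block."""
    block = {"type": "text", "text": text}
    if mark:
        block["cache_control"] = {"type": "ephemeral"}
    return {"role": role, "content": [block]}


def process(messages, cache):
    """Hypothetical simulation: return (blocks read, blocks written)."""
    pairs = [(m["role"], b) for m in messages for b in m["content"]]
    keys = [(role, b["text"]) for role, b in pairs]
    # Number of blocks up to and including the last breakpoint.
    end = max((i + 1 for i, (_, b) in enumerate(pairs) if "cache_control" in b), default=0)
    # Assumption: reuse the longest prefix an earlier request cached.
    read = next((n for n in range(end, 0, -1) if tuple(keys[:n]) in cache), 0)
    if end:
        cache.add(tuple(keys[:end]))
    return read, end - read


cache = set()
doc, reply = "LONG DOCUMENT", "A summary."
turn1 = process([msg("user", doc, True)], cache)
turn2 = process(
    [msg("user", doc), msg("assistant", reply), msg("user", "Shorter.", True)], cache
)
turn3 = process(
    [msg("user", doc), msg("assistant", reply), msg("user", "Shorter."),
     msg("assistant", "Brief."), msg("user", "Thanks.", True)], cache
)
print(turn1, turn2, turn3)  # (0, 1) (1, 2) (3, 2)
```

On the third turn, three blocks are read from the cache, and one of them is an assistant message.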

Breakpoint Location

You're not restricted to text blocks in messages! You can also add cache breakpoints to system prompts and tool definitions. These are the most common caching opportunities, since they rarely change between requests.

python
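# Tool definitions with cache breakpoint
# The first two tool schemas are assumed to be defined elsewhere
tools = [
  add_duration_to_datetime_schema,
  get_current_datetime_schema,
  {
    "name": "set_reminder",
    "description": "Sets a reminder...",
    "input_schema": { ... },  # schema omitted
    # A breakpoint on the last tool caches all three definitions
    "cache_control": {"type": "ephemeral"}
  }
]

# System prompt with cache breakpoint (a list of blocks, not a plain string)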
system = [
  {
    "type": "text",
    "text": "You are a senior software...",
    "cache_control": {"type": "ephemeral"}
  }
]
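Since both cases mark the last item of a list, one small helper can cover them. The sketch below only assembles the request arguments and does not call the API; mark_last, the tool definitions, the prompt texts, the model ID, and max_tokens are illustrative assumptions.

```python
def mark_last(items):
    """Hypothetical helper: copy a non-empty list, marking its last item."""
    *head, last = items
    return [*head, {**last, "cache_control": {"type": "ephemeral"}}]


# Hypothetical tools that take no input, to keep the example short.
no_input = {"type": "object", "properties": {}}
tool_schemas = [
    {"name": "get_time", "description": "Returns the time.", "input_schema": no_input},
    {"name": "get_date", "description": "Returns the date.", "input_schema": no_input},
]
system_blocks = [{"type": "text", "text": "You are a helpful assistant."}]

request = {
    "model": "claude-haiku-4-5",  # assumed model ID; check the current model list
    "max_tokens": 1024,  # assumed value
    "tools": mark_last(tool_schemas),
    "system": mark_last(system_blocks),
    "messages": [{"role": "user", "content": "What time is it?"}],
}
print(["cache_control" in tool for tool in request["tools"]])  # [False, True]
```

With the Anthropic Python SDK, a dictionary like this could be passed as client.messages.create(**request).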

Cache Ordering

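Behind the scenes, tools, system prompts, and messages get joined together in that specific order when fed into Claude. A breakpoint caches everything up to it in this order, so changing an earlier part (a tool definition, for example) invalidates every breakpoint that comes after it.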

[Figure: In both requests, the cache breakpoint is on Tool 3, before the system prompt and messages; Request 2's assistant message changed.]

You can add up to four cache breakpoints per request. If your only breakpoint is on your last tool, all of the tool definitions get cached, but the system prompt and messages don't. Multiple breakpoints give you fine-grained control over what gets cached, based on which parts of your requests change.
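To see how ordering and multiple breakpoints interact, here's a minimal sketch that joins the parts in order and checks which prefixes survive a change. The helper names and block contents are hypothetical, the blocks are stripped down to the fields the comparison needs, and the local check for the four-breakpoint limit is an addition for illustration.

```python
MAX_BREAKPOINTS = 4
MARK = {"cache_control": {"type": "ephemeral"}}


def cached_prefixes(tools, system, messages):
    """Hypothetical helper: return one prefix of blocks per breakpoint."""
    # Join in the order Claude sees them (message roles are ignored here).
    blocks = tools + system + [b for m in messages for b in m["content"]]
    ends = [i + 1 for i, block in enumerate(blocks) if "cache_control" in block]
    if len(ends) > MAX_BREAKPOINTS:
        raise ValueError("at most four cache breakpoints are allowed")
    return [blocks[:end] for end in ends]


def build(tool_1="Tool 1", system="System prompt", reply="Reply"):
    """Hypothetical request with breakpoints on Tool 3 and the system prompt."""
    tools = [{"name": tool_1}, {"name": "Tool 2"}, {"name": "Tool 3", **MARK}]
    messages = [
        {"role": "user", "content": [{"text": "Question"}]},
        {"role": "assistant", "content": [{"text": reply}]},
    ]
    return cached_prefixes(tools, [{"text": system, **MARK}], messages)


def hits(**changes):
    """Report, per breakpoint, whether the prefix matches the original request."""
    return [old == new for old, new in zip(build(), build(**changes))]


print(hits(reply="New reply"))    # [True, True]
print(hits(system="New system"))  # [True, False]
print(hits(tool_1="New tool"))    # [False, False]
```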

Minimum Content Length

There's a minimum length for caching, and it depends on the model. For Claude Haiku 4.5, the model this course uses, content must be at least 4,096 tokens long to be cached. The minimum applies to the combined length of everything up to the breakpoint, not to each block individually.
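A quick arithmetic sketch of that rule: the function name and per-block token counts below are made up for illustration, and only the 4,096 threshold comes from the lesson.

```python
MIN_CACHEABLE_TOKENS = 4096  # minimum for Claude Haiku 4.5


def meets_minimum(token_counts, breakpoint_index):
    """Hypothetical helper: sum all blocks up to and including the breakpoint."""
    return sum(token_counts[: breakpoint_index + 1]) >= MIN_CACHEABLE_TOKENS


# Hypothetical counts for the tools, the system prompt, and a first message.
counts = [1500, 1800, 1000]
print(meets_minimum(counts, 1))  # False: 1,500 + 1,800 = 3,300 tokens
print(meets_minimum(counts, 2))  # True: 3,300 + 1,000 = 4,300 tokens
```

No single block reaches 4,096 tokens here, yet a breakpoint on the third one qualifies.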

A message like "Hi there!" is far too short to be cached, but a genuinely long prompt reaches the minimum. Content under the minimum is simply processed without caching, and no error comes back. To check whether this happened, look at the response's usage: cache_creation_input_tokens and cache_read_input_tokens will both be 0.
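One way to turn those two fields into a readable status is sketched below. The cache_status function and the token numbers are hypothetical, and SimpleNamespace stands in for the response's usage object so the example runs without an API call.

```python
from types import SimpleNamespace


def cache_status(usage):
    """Hypothetical helper: summarize what the cache did for one response."""
    # Treat None as 0 in case a field is not populated.
    written = usage.cache_creation_input_tokens or 0
    read = usage.cache_read_input_tokens or 0
    if written and read:
        return "read and write"
    if written:
        return "write"
    if read:
        return "read"
    return "not cached"


def fake_usage(written, read):
    """Hypothetical stand-in for response.usage."""
    return SimpleNamespace(
        cache_creation_input_tokens=written, cache_read_input_tokens=read
    )


print(cache_status(fake_usage(0, 0)))     # not cached
print(cache_status(fake_usage(5000, 0)))  # write
print(cache_status(fake_usage(0, 5000)))  # read
```

In real code, you would pass response.usage instead of the fake object.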

The key to effective prompt caching is to identify the parts of your requests that stay the same (usually your system prompts and tool definitions) and place breakpoints at the end of them, so that follow-up requests read as much as possible from the cache instead of reprocessing it.