After Claude requests a tool call, you need to execute the function and send the results back. This completes the tool use workflow by providing Claude with the information it requested.

Running the Tool Function

When Claude responds with a tool use block, you extract the input parameters and call your function. Here's how to access the tool parameters:

python
# Access the tool use block
tool_use_block = response.content[1]

# Get the input parameters
input_params = tool_use_block.input

# Call your function with the parameters
result = get_current_datetime(**input_params)

The double asterisk (**) unpacks the dictionary into keyword arguments that your function expects.
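
To see what the unpacking does, here's a minimal sketch. It assumes get_current_datetime takes a single date_format argument, which is a hypothetical signature chosen for illustration; your own function may differ.

```python
from datetime import datetime


# Assumption: date_format is a hypothetical parameter for this example
def get_current_datetime(date_format="%Y-%m-%d %H:%M:%S"):
    return datetime.now().strftime(date_format)


# Stand-in for tool_use_block.input
input_params = {"date_format": "%H:%M:%S"}

# Equivalent to get_current_datetime(date_format="%H:%M:%S")
result = get_current_datetime(**input_params)

# A key that doesn't match any parameter name raises a TypeError
try:
    get_current_datetime(**{"fmt": "%H:%M:%S"})
    mismatch_raised = False
except TypeError:
    mismatch_raised = True
```

Because each dictionary key becomes a keyword argument, the property names in your tool schema need to line up with your function's parameter names.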

Tool Result Block

After running the tool, you send the output back to Claude in a tool result block. Besides its type, which is always "tool_result", this block has three important properties:

[Figure: Example tool result block with type "tool_result", content "12:47:13", is_error False, and a matching tool_use_id.]

  • tool_use_id - Must match the id of the tool use block this result answers
  • content - The output from your tool function, converted to a string
  • is_error - Set to true if the tool failed during execution, so Claude treats the content as an error message
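
One way to fill in all three properties is a small wrapper around the tool call. This is a sketch rather than a required pattern: the helper make_tool_result, the two stub tools, the example IDs, and the choice to serialize non-string output as JSON are all assumptions for illustration.

```python
import json


# Hypothetical helper: runs a tool and wraps the outcome in a tool result block
def make_tool_result(tool_use_id, func, params):
    try:
        output = func(**params)
        # Assumption: non-string output is serialized as JSON
        content = output if isinstance(output, str) else json.dumps(output)
        is_error = False
    except Exception as exc:
        # Report the failure to Claude instead of crashing the application
        content = f"{type(exc).__name__}: {exc}"
        is_error = True
    return {
        "type": "tool_result",
        "tool_use_id": tool_use_id,
        "content": content,
        "is_error": is_error,
    }


# Hypothetical stub tools and IDs, one call that succeeds and one that fails
def fixed_time():
    return "12:47:13"


def broken_clock():
    raise ValueError("clock unavailable")


ok_result = make_tool_result("example_id_1", fixed_time, {})
error_result = make_tool_result("example_id_2", broken_clock, {})
```

Catching the exception means a failed call still produces a result block, which gives Claude a chance to explain the problem or try different input.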

Handling Multiple Tool Calls

Claude can request multiple tool calls in a single response. For example, if a user asks "What's 10 + 10 and what's 30 + 30?", Claude might send two separate tool use blocks:

[Figure: Claude sends two calculator tool use blocks, ab3 for 10 + 10 and po9 for 30 + 30. The results come back as po9 (output 60), then ab3 (output 20).]

Each tool use block gets a unique ID, and you must match these IDs when sending back results:

[Figure: Claude returns tool use blocks ab3 for 10 + 10 and po9 for 30 + 30. Our server replies with po9 (output 60), then ab3 (output 20).]

This ID system ensures Claude can correctly match each result with its corresponding request, even if the results arrive in a different order.
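
Here's a minimal sketch of handling both calls. It reuses the IDs ab3 and po9 from the example, but the calculator's input shape (two numbers, a and b) is an assumption, and the SimpleNamespace objects are stand-ins for a real response.

```python
from types import SimpleNamespace


# Assumption: the calculator tool takes two numbers, a and b, and adds them
def calculator(a, b):
    return a + b


# Stand-in for response.content: one text block and two tool use blocks
content = [
    SimpleNamespace(type="text", text="I'll calculate both sums."),
    SimpleNamespace(type="tool_use", id="ab3", name="calculator", input={"a": 10, "b": 10}),
    SimpleNamespace(type="tool_use", id="po9", name="calculator", input={"a": 30, "b": 30}),
]

# Keep only the tool use blocks
tool_uses = [block for block in content if block.type == "tool_use"]

# Run them in reverse order to show that the ID, not the position, does the matching
results = [
    {
        "type": "tool_result",
        "tool_use_id": block.id,
        "content": str(calculator(**block.input)),
        "is_error": False,
    }
    for block in reversed(tool_uses)
]

# Both results go back together in one user message
followup_message = {"role": "user", "content": results}
```

The results list holds po9 ("60") first and ab3 ("20") second, and each entry still points at the request it answers.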

Sending the Follow-up Request

Your follow-up request to Claude must include the complete conversation history (including Claude's message containing the tool use block) plus the new tool result, which you send as a user message:

python
messages.append({
    "role": "user",
    "content": [{
        "type": "tool_result",
        "tool_use_id": response.content[1].id,
        "content": result,
        "is_error": False
    }]
})

The conversation flow looks like this:

[Figure: Our server sends Claude the tool schema, the question "What's the current time?", the tool use block, and the tool result block.]

Remember to include the tool schema in your follow-up request, even though Claude probably won't need to call tools again. Claude needs the schema to understand the tool references in the conversation history.
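
As a rough sketch, the pieces of the follow-up request might fit together like this. The schema contents, the date_format parameter, the ID example_id, the max_tokens value, and the model name are all placeholders, not values from a real exchange.

```python
# Assumption: a hypothetical schema for the datetime tool
get_current_datetime_schema = {
    "name": "get_current_datetime",
    "description": "Returns the current date and time in the given format.",
    "input_schema": {
        "type": "object",
        "properties": {"date_format": {"type": "string"}},
    },
}

messages = [
    # The original question
    {"role": "user", "content": "What's the current time?"},
    # Claude's tool request ("example_id" is a placeholder ID)
    {"role": "assistant", "content": [{
        "type": "tool_use",
        "id": "example_id",
        "name": "get_current_datetime",
        "input": {"date_format": "%H:%M:%S"},
    }]},
    # The tool result, pointing back at the same ID
    {"role": "user", "content": [{
        "type": "tool_result",
        "tool_use_id": "example_id",
        "content": "12:47:13",
        "is_error": False,
    }]},
]

request = {
    "model": "your-model-name",  # Placeholder: use the same model as the first request
    "max_tokens": 1024,          # Placeholder limit
    "messages": messages,
    "tools": [get_current_datetime_schema],  # The schema is sent again
}
```

Assuming you're using an Anthropic Python client named client, you could send this with client.messages.create(**request).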

Complete Workflow

Here's the full process:

  1. User asks a question requiring tool use
  2. Claude responds with a tool use block
  3. You execute the requested tool function
  4. You send a follow-up request with the tool result
  5. Claude provides a final answer using the tool output

The follow-up request includes your complete message history, the tool result block, and the tool schema. Unless it needs another tool call, Claude then responds with a regular text message that incorporates the output of your tool.
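
The five steps can be sketched as a loop that repeats until Claude stops asking for tools. The function run_conversation, the max_turns cap, and the scripted fake client are hypothetical additions so the example runs offline; it assumes a response's stop_reason is "tool_use" whenever Claude is requesting a tool.

```python
from types import SimpleNamespace as NS


# Hypothetical helper: loops until Claude answers without requesting a tool
def run_conversation(client, model, messages, schemas, functions, max_turns=5):
    for _ in range(max_turns):
        # Send the full history and the tool schemas on every request
        response = client.messages.create(
            model=model, max_tokens=1024, messages=messages, tools=schemas
        )
        messages.append({"role": "assistant", "content": response.content})

        # No tool requested, so return the final text answer
        if response.stop_reason != "tool_use":
            return "".join(b.text for b in response.content if b.type == "text")

        # Run every requested tool and collect one result per tool use block
        results = []
        for block in response.content:
            if block.type != "tool_use":
                continue
            try:
                output, is_error = str(functions[block.name](**block.input)), False
            except Exception as exc:
                output, is_error = f"{type(exc).__name__}: {exc}", True
            results.append({
                "type": "tool_result",
                "tool_use_id": block.id,
                "content": output,
                "is_error": is_error,
            })
        messages.append({"role": "user", "content": results})
    raise RuntimeError("No final answer within max_turns")


# Assumption: a fake client that replays two scripted responses
scripted = iter([
    NS(stop_reason="tool_use", content=[
        NS(type="tool_use", id="example_id", name="get_current_datetime", input={}),
    ]),
    NS(stop_reason="end_turn", content=[NS(type="text", text="It's 12:47:13.")]),
])
fake_client = NS(messages=NS(create=lambda **kwargs: next(scripted)))

# Placeholder schema and a stub tool that returns a fixed time
schemas = [{
    "name": "get_current_datetime",
    "description": "Returns the current time.",
    "input_schema": {"type": "object", "properties": {}},
}]
functions = {"get_current_datetime": lambda: "12:47:13"}

history = [{"role": "user", "content": "What's the current time?"}]
answer = run_conversation(fake_client, "your-model-name", history, schemas, functions)
```

Looping instead of sending exactly one follow-up covers the case where Claude needs a second round of tool calls, and the cap keeps a misbehaving tool from triggering endless requests.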