Structure with XML tags

Lesson 19 · 7 min

When a prompt includes a lot of content, Claude can struggle to tell which pieces of text belong together or what each section represents. XML tags are a simple way to add structure and clarity to your prompts, especially when you're interpolating large amounts of data.

Why Structure Matters

Consider a prompt that asks Claude to analyze 20 pages of sales records. Without clear boundaries, Claude might have trouble telling where your instructions end and the data you want analyzed begins.

[Figure: A prompt with no XML tags. It asks for a decision report, interpolates sales_records, then lists five numbered steps.]

In the example above, nothing marks where the sales records stop and the numbered steps start, which makes it harder for Claude to parse your intent. Wrapping each content section in XML tags creates explicit delimiters that show Claude how your prompt is organized.
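
Here's a minimal sketch of how that ambiguity can arise. The records and steps are made-up placeholders, not the ones from the lesson's prompt, and they're deliberately both numbered so you can see them blur together when nothing separates them.

```python
# Hypothetical placeholder data: numbered rows that look like instructions.
sales_records = "1. Product A, 120 units\n2. Product B, 80 units"

# Hypothetical placeholder steps, numbered the same way as the records.
steps = "1. Summarize the trend\n2. Recommend an action"

# Without tags, the records and the steps form one run of numbered lines.
untagged = f"Write a decision report.\n{sales_records}\n{steps}"

# With tags, the start and end of the data are marked explicitly.
tagged = (
    "Write a decision report.\n"
    f"<sales_records>\n{sales_records}\n</sales_records>\n"
    f"{steps}"
)

print(untagged)
print("-" * 30)
print(tagged)
```

Both strings carry the same information. The only difference is the pair of tags, which marks the first two numbered lines as data rather than as tasks.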

Using XML Tags for Clarity

XML tags act as containers that separate distinct portions of your prompt. You choose the tag names yourself, so pick names that describe what's inside:

[Figure: A prompt for a one-page decision report on a 30% sales drop, with the records in sales_records tags and five analysis steps.]

In this case, wrapping the sales data in <sales_records> tags makes it immediately clear what that content represents. The tag name itself provides context about the data type.
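
If you build prompts in code, a small helper can keep each opening and closing tag matched. This is one possible sketch: the wrap and build_report_prompt functions are hypothetical names, the instruction wording is paraphrased, and the records and steps are placeholders you'd replace with your own.

```python
def wrap(tag: str, content: str) -> str:
    """Hypothetical helper: enclose content in a matching pair of tags."""
    return f"<{tag}>\n{content.strip()}\n</{tag}>"


def build_report_prompt(records: str, steps: list[str]) -> str:
    """Hypothetical helper: join the request, tagged records, and steps."""
    # Number the steps starting from 1, one per line.
    numbered = "\n".join(
        f"{i}. {step}" for i, step in enumerate(steps, start=1)
    )
    # Blank lines separate the three parts of the prompt.
    return "\n\n".join([
        "Write a one-page decision report on our 30% sales drop.",
        wrap("sales_records", records),
        numbered,
    ])


# Placeholder inputs for illustration only.
prompt = build_report_prompt(
    records="month,units\nJan,100\nFeb,70",
    steps=["Summarize the data", "Recommend next actions"],
)
print(prompt)
```

Because the tag name is written once and reused for both delimiters, a typo can't leave you with a mismatched pair.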

A Practical Example

Here's a more dramatic example of why structure matters. The "Not Great" version is a debugging request with code and documentation mixed together:

[Figure: The same debugging prompt twice. "Not Great" runs the code and docs together; "Better" separates them with my_code and docs tags.]

Without clear boundaries, Claude has to guess which parts are the buggy code and which parts are documentation, since both contain similar-looking code. The "Better" version uses XML tags to separate them:

<my_code>
from datavortex import Pipeline, DataSource

def process_data(input_file, output_file):
    pipeline = Pipeline()
    source = DataSource.from_csv(input_file)
</my_code>

<docs>
# Creating a data source from data vortex
csv_source = DataSource.from_csv("data.csv")
</docs>

Now Claude can easily identify what needs debugging versus what serves as reference material.
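
As a rough sketch, here's how you might assemble that debugging prompt in Python. The code and docs are the lesson's snippets held as plain strings, so datavortex doesn't need to be installed. The build_debug_prompt name and the opening instruction are assumptions for illustration.

```python
# The snippets are only text to embed; nothing here imports datavortex.
my_code = """from datavortex import Pipeline, DataSource

def process_data(input_file, output_file):
    pipeline = Pipeline()
    source = DataSource.from_csv(input_file)"""

docs = """# Creating a data source from data vortex
csv_source = DataSource.from_csv("data.csv")"""


def build_debug_prompt(code: str, reference: str) -> str:
    """Hypothetical helper: tag the code and its reference docs separately."""
    # The instruction wording is an assumption; it names both tags so the
    # role of each section is stated directly.
    return (
        "Debug the code in the my_code tags, using the docs tags as reference.\n\n"
        f"<my_code>\n{code}\n</my_code>\n\n"
        f"<docs>\n{reference}\n</docs>"
    )


prompt = build_debug_prompt(my_code, docs)
print(prompt)
```

Mentioning the tag names in the instruction ties each section to its job: one is the thing to fix, the other is the thing to consult.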

Applying Structure to Your Prompts

Even when your interpolated content isn't massive, XML tags can still improve clarity. For example, when generating meal plans, you might group athlete information together:

<athlete_information>
- Height: {prompt_inputs["height"]}
- Weight: {prompt_inputs["weight"]}
- Goal: {prompt_inputs["goal"]}
- Dietary restrictions: {prompt_inputs["restrictions"]}
</athlete_information>

This makes it explicit that these values represent external input about the athlete, rather than part of your instructions.
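
The curly-brace placeholders look like Python f-string syntax. Assuming prompt_inputs is a dictionary with those four keys, a minimal sketch of the full prompt might look like this. The build_meal_plan_prompt name, the instruction line, and the sample values are all hypothetical.

```python
def build_meal_plan_prompt(prompt_inputs: dict[str, str]) -> str:
    """Hypothetical helper: fill the athlete template from a dictionary."""
    # The instruction line is an assumption; the tagged block follows the lesson.
    return f"""Generate a meal plan for the athlete described below.

<athlete_information>
- Height: {prompt_inputs["height"]}
- Weight: {prompt_inputs["weight"]}
- Goal: {prompt_inputs["goal"]}
- Dietary restrictions: {prompt_inputs["restrictions"]}
</athlete_information>"""


# Made-up sample values for illustration only.
sample_inputs = {
    "height": "180 cm",
    "weight": "75 kg",
    "goal": "build muscle",
    "restrictions": "vegetarian",
}
prompt = build_meal_plan_prompt(sample_inputs)
print(prompt)
```

A value like "build muscle" could read as an instruction on its own. Inside the tags, it's clearly labeled as a fact about the athlete.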

Key Benefits

  • Add the most value when you include large amounts of context or data
  • Serve as clear delimiters that help Claude tell different content types apart
  • Help Claude understand how the different parts of your prompt relate
  • Make your prompts more maintainable and easier to debug
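
One way tags make debugging easier is that you can pull a single section back out of a finished prompt and check what was actually interpolated. This sketch uses a hypothetical extract_section helper and assumes each tag appears once, has no attributes, and isn't nested inside a tag of the same name.

```python
import re


def extract_section(prompt: str, tag: str) -> str:
    """Hypothetical helper: return the text inside the first matching tag pair."""
    name = re.escape(tag)
    # DOTALL lets "." match newlines; ".*?" stops at the first closing tag.
    match = re.search(rf"<{name}>(.*?)</{name}>", prompt, flags=re.DOTALL)
    if match is None:
        raise ValueError(f"No {tag} section found")
    return match.group(1).strip()


# Placeholder prompt for illustration only.
prompt = "Fix this.\n<my_code>\nx = 1\n</my_code>\n<docs>\nx is an int\n</docs>"
print(extract_section(prompt, "my_code"))  # prints: x = 1
```

A regular expression is used instead of an XML parser because a prompt with free text around its tags usually isn't a well-formed XML document.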

XML tags are particularly valuable in complex prompts that mix instructions, data, examples, and other content types. The clearer the structure, the better Claude can understand and respond to what you're asking for.
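
For a prompt that mixes several content types, you could generate every section the same way. This is a minimal sketch: build_prompt, the tag names, and the section contents are hypothetical, and the closing-tag check is an added safeguard rather than something the lesson requires.

```python
def build_prompt(sections: dict[str, str]) -> str:
    """Hypothetical helper: wrap each section in its own tag, in order."""
    blocks = []
    for tag, content in sections.items():
        closing = f"</{tag}>"
        # Content containing its own closing tag would end the section early.
        if closing in content:
            raise ValueError(f"Content for {tag} contains its closing tag")
        blocks.append(f"<{tag}>\n{content.strip()}\n{closing}")
    # Blank lines keep the sections visually separate.
    return "\n\n".join(blocks)


# Placeholder tag names and contents for illustration only.
prompt = build_prompt({
    "instructions": "Summarize the data in one sentence.",
    "data": "Jan,100\nFeb,70",
    "example_output": "Sales rose slightly from March to April.",
})
print(prompt)
```

Python dictionaries preserve insertion order, so the sections appear in the prompt in the order you list them.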