When you ask Claude to generate structured data like JSON, Python code, or bulleted lists, you'll often run into a common problem: Claude tries to be helpful by adding explanatory text around the content. That's usually welcome, but sometimes you need the raw data and nothing else.

[Figure: EventBridge Rule Generator app with the input "Rule to monitor EC2 instances", a Generate button, and clean JSON with a copy button.]

Consider a web app that generates AWS EventBridge rules. Users enter a description, click Generate, and expect clean JSON they can immediately copy and use. If Claude wraps the JSON in a markdown code block with explanatory text before and after it, users can't simply hit "copy all"; they have to select the JSON portion by hand.
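
The same wrapping also breaks code that consumes the response. Here is a minimal sketch of the failure, using a made-up reply (not real Claude output) and a hypothetical helper named is_valid_json:

```python
import json

FENCE = "`" * 3  # three backticks, the markdown code fence

# Made-up examples for illustration, not captured model output.
raw = '{"source": ["aws.ec2"]}'
wrapped = f"Here is your rule:\n\n{FENCE}json\n{raw}\n{FENCE}\n\nIt matches EC2 events."


def is_valid_json(text):
    """Hypothetical helper: return True if text parses as JSON."""
    try:
        json.loads(text)
        return True
    except json.JSONDecodeError:
        return False


print(is_valid_json(raw))      # True
print(is_valid_json(wrapped))  # False
```

Both strings contain the same rule, but only the unwrapped one parses.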

[Figure: Claude is asked for a user profile as JSON, a bulleted list of tasks, and Python for data analysis, and returns only that.]

This problem shows up whenever you generate structured data: Claude tends to explain its work, but in many cases you want only the content you asked for.

Combining Stop Sequences with Assistant Message Prefilling

The solution combines two techniques we've covered: stop sequences and assistant message prefilling. Here's how it works in practice:

python
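messages = []

add_user_message(messages, "Generate a very short EventBridge rule as JSON")

# Prefill: start Claude's reply with the opening of a JSON code block
add_assistant_message(messages, "```json")

# Stop sequence: end generation when Claude tries to close the code block
text = chat(messages, stop_sequences=["```"])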

When you run this code, you get back just the JSON content without any markdown formatting or additional commentary.
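
The snippet relies on three helpers: add_user_message, add_assistant_message, and chat. If you don't have them at hand, here is one possible sketch using the anthropic Python SDK, not necessarily the exact versions used earlier. The CLAUDE_MODEL environment variable, the max_tokens value, and the optional client parameter are assumptions, and the model you choose is assumed to accept a prefilled assistant message.

```python
import os


def add_user_message(messages, text):
    messages.append({"role": "user", "content": text})


def add_assistant_message(messages, text):
    # When this is the last message, Claude continues from its text (the prefill).
    messages.append({"role": "assistant", "content": text})


def chat(messages, stop_sequences=None, client=None):
    # Assumption: client is optional so a stub can be passed in for testing.
    if client is None:
        import anthropic
        client = anthropic.Anthropic()  # reads ANTHROPIC_API_KEY

    params = {
        # Assumption: CLAUDE_MODEL is a hypothetical variable holding your model ID.
        "model": os.environ.get("CLAUDE_MODEL", ""),
        "max_tokens": 1000,  # assumed limit, adjust as needed
        "messages": messages,
    }
    if stop_sequences:
        params["stop_sequences"] = stop_sequences

    response = client.messages.create(**params)
    # Join the text blocks; the result is empty if nothing was generated.
    return "".join(b.text for b in response.content if b.type == "text")
```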

How It Works Behind the Scenes

[Figure: A stop sequence and a prefilled assistant message that opens a JSON block make Claude write only the JSON, not a description.]

Here's what happens when Claude processes your request:

  1. Claude reads your user message and thinks "I need to write a full rule and probably describe it"
  2. It sees the prefilled assistant message and assumes it already started writing the JSON markdown block
  3. Claude thinks "Oh, I've already started the JSON part, so I just need to write the actual JSON content"
  4. It generates the JSON content
  5. When Claude tries to close the markdown block with ```, it hits the stop sequence and generation stops immediately

The response contains only what Claude wrote between the prefilled start and the stop sequence. Neither the prefill nor the stop sequence itself is included, so you get exactly the content you wanted.
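
The cut-off in the last step can be imitated offline. This is a rough simulation, not how the API works internally: the real service halts during generation, while this sketch truncates a finished string. The apply_stop helper and the sample continuation are made up for illustration.

```python
FENCE = "`" * 3  # three backticks, the markdown code fence


def apply_stop(continuation, stop_sequences):
    """Hypothetical helper: cut text at the earliest stop sequence, excluding it."""
    positions = [continuation.find(seq) for seq in stop_sequences]
    hits = [pos for pos in positions if pos != -1]  # find() returns -1 on a miss
    return continuation[:min(hits)] if hits else continuation


# Made-up text Claude might write after the prefill if nothing stopped it.
continuation = '\n{"source": ["aws.ec2"]}\n' + FENCE + "\n\nIt matches EC2 events."

text = apply_stop(continuation, [FENCE])
print(repr(text))  # '\n{"source": ["aws.ec2"]}\n'
```

The prefill removes the introduction and the stop sequence removes the trailing commentary, but the newlines just inside the fence survive.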

Cleaning Up the Output

The returned text might have extra newlines at the start and end, which are easy to remove:

python
import json

# Trim surrounding whitespace, then parse; json.loads raises an error if the JSON is invalid
parsed_json = json.loads(text.strip())
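
An app like the rule generator would probably also want to reject malformed output and pretty-print the result for the copy button. A minimal sketch, assuming the rule should be a JSON object; format_rule is a hypothetical name and the sample input is made up:

```python
import json


def format_rule(text):
    """Hypothetical helper: return indented JSON, or None if text is unusable."""
    try:
        rule = json.loads(text.strip())
    except json.JSONDecodeError:
        return None  # e.g. the output was cut off before the JSON was complete
    if not isinstance(rule, dict):
        return None  # assumption: a rule is a JSON object, not a list or scalar
    return json.dumps(rule, indent=2)


print(format_rule('\n{"source": ["aws.ec2"]}\n'))  # made-up sample input
```

Returning None leaves the caller free to retry the request or show an error message instead of displaying broken JSON.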

This technique isn't limited to JSON. Whether you're generating Python code, bulleted lists, or another structured format, use assistant message prefilling to start the response and a stop sequence to end it exactly where you want.
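
One way to reuse the idea is to keep an opening and closing delimiter for each format. In this sketch, DELIMITERS and build_request are hypothetical names, and using a markdown fence for lists is an assumption rather than a required convention:

```python
FENCE = "`" * 3  # three backticks, the markdown code fence

# Hypothetical table mapping a format to its (prefill, stop sequence) pair.
DELIMITERS = {
    "json": (FENCE + "json", FENCE),
    "python": (FENCE + "python", FENCE),
    "list": (FENCE + "markdown", FENCE),  # assumption: fence the list as markdown
}


def build_request(prompt, fmt):
    """Hypothetical helper: return the messages and stop sequences for a format."""
    prefill, stop = DELIMITERS[fmt]
    messages = [
        {"role": "user", "content": prompt},
        {"role": "assistant", "content": prefill},  # Claude continues from here
    ]
    return messages, [stop]


messages, stops = build_request("Write Python for data analysis", "python")
# Then call: chat(messages, stop_sequences=stops)
```

Pick a closing delimiter that is unlikely to appear inside the content itself, because generation ends at its first occurrence.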

This approach gives you precise control over where Claude's output starts and ends, so your application receives clean, usable data without formatting or commentary that could break downstream processing.