Text chunking is one of the most critical steps in building a RAG (Retrieval-Augmented Generation) pipeline. Chunks are what the retriever searches over and inserts into your prompts, so how you break up your documents directly affects the quality of the entire system. A poor chunking strategy can put irrelevant context into your prompts and lead your AI to give completely wrong answers.

Consider this example: you have a document with sections on medical research and software engineering. If you chunk poorly, a user asking "How many bugs did engineers fix this year?" might get information about medical research instead of software engineering, simply because the medical section happened to contain the word "bug" in a different context.

This demonstrates why chunking strategy matters so much. The goal is to create chunks that maintain semantic coherence and provide meaningful context when retrieved.
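
The "bug" scenario can be reproduced with a toy sketch. The sample sentences and the helper names (`score`, `retrieve`) are hypothetical, and simple word overlap stands in for whatever retriever a real pipeline would use.

```python
import re


def words(text):
    # Lowercase the text and collect its distinct alphanumeric words
    return set(re.findall(r"[a-z0-9]+", text.lower()))


def score(query, chunk):
    # Assumption: shared-word count stands in for a real relevance score
    return len(words(query) & words(chunk))


def retrieve(query, chunks):
    # Return the chunk with the highest score
    return max(chunks, key=lambda chunk: score(query, chunk))


# Hypothetical sample text
query = "How many bugs did engineers fix this year?"
medical = "Medical Research: this year we tracked many stomach bugs."
software_1 = "Software Engineering: our engineers had a busy year."
software_2 = "They managed to fix 40 bugs this spring."

# Poor chunking tears the software section into two weaker pieces
poor_chunks = [medical, software_1, software_2]
# Coherent chunking keeps the software section together
good_chunks = [medical, software_1 + " " + software_2]

print(retrieve(query, poor_chunks))  # the medical chunk wins (4 shared words)
print(retrieve(query, good_chunks))  # the software chunk wins (5 shared words)
```

The text and the retriever are identical in both calls; only the chunk boundaries differ.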

Three Main Chunking Strategies

There are three primary approaches to chunking text, each with distinct advantages and trade-offs:
- Size-based: Divide text into strings of roughly equal length
- Structure-based: Split on document structure (headers, paragraphs, sections)
- Semantic-based: Group related sentences or sections using NLP techniques

Size-Based Chunking

Size-based chunking is the most straightforward approach. You divide your document into chunks of approximately equal character or word count. It's easy to implement and works across document types because it makes no assumptions about their structure.
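
A minimal sketch of the word-count variant, assuming words are separated by whitespace. The name `chunk_by_word` and the default of 100 words are hypothetical.

```python
def chunk_by_word(text, words_per_chunk=100):
    # Hypothetical helper; the default size is an arbitrary starting point
    if words_per_chunk <= 0:
        raise ValueError("words_per_chunk must be positive")
    # Assumption: whitespace separates words
    words = text.split()
    # Take consecutive, non-overlapping slices; the last one may be shorter
    return [
        " ".join(words[i:i + words_per_chunk])
        for i in range(0, len(words), words_per_chunk)
    ]


print(chunk_by_word("one two three four five", words_per_chunk=2))
# ['one two', 'three four', 'five']
```

Rejoining with single spaces discards the original line breaks and indentation, which may matter if your documents rely on layout.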

However, this approach has clear downsides. Sentences, and with character counts even individual words, get cut off midway, and chunks lose important context. For example, a chunk might not include the section header that explains what its content is actually about.
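
Both problems show up in a short sketch. The sample text and the 30-character size are hypothetical, chosen only to make the cut easy to see.

```python
# Hypothetical sample text and chunk size
text = "## Software Engineering\nEngineers fixed many bugs."
size = 30

# Fixed-size character slices with no overlap
pieces = [text[i:i + size] for i in range(0, len(text), size)]

for piece in pieces:
    print(repr(piece))
# '## Software Engineering\nEngine'
# 'ers fixed many bugs.'
```

The word "Engineers" is split in two, and the second chunk mentions "bugs" without the header that says which kind.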

A common mitigation is to add overlap between chunks. Each chunk repeats some characters from its neighbor, so a short word or phrase cut off at the end of one chunk can still appear intact at the start of the next.
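
Overlap costs extra chunks, and a quick calculation shows roughly how many. The symbols are introduced here for illustration: assume a text of length $L$, a chunk size $s$, and an overlap $o$ with $0 \le o < s < L$. Each new chunk starts $s - o$ characters after the previous one, and chunking stops once a chunk reaches the end of the text, so the number of chunks $n$ is:

$$
n = 1 + \left\lceil \frac{L - s}{s - o} \right\rceil
$$

For a hypothetical text with $L = 1000$ and $s = 150$, no overlap gives $n = 1 + \lceil 850 / 150 \rceil = 7$, while $o = 20$ gives $n = 1 + \lceil 850 / 130 \rceil = 8$. The formula also shows why the overlap must stay smaller than the chunk size: at $o = s$ the window never advances.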

Here's a basic implementation of character-based chunking with overlap:

def chunk_by_char(text, chunk_size=150, chunk_overlap=20):
    # An overlap as large as the chunk would never advance and loop forever
    if not 0 <= chunk_overlap < chunk_size:
        raise ValueError("chunk_overlap must be >= 0 and < chunk_size")
    chunks = []
    start_idx = 0
    while start_idx < len(text):
        end_idx = min(start_idx + chunk_size, len(text))
        chunk_text = text[start_idx:end_idx]
        chunks.append(chunk_text)
        # Step back by the overlap, or stop once the end of the text is reached
        start_idx = (
            end_idx - chunk_overlap if end_idx < len(text) else len(text)
        )
    return chunks

Structure-Based Chunking

Structure-based chunking follows the natural organization of your documents. If you're working with Markdown files, you can split on headers. For other formats, you might split on paragraphs or other structural elements.
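
A minimal sketch of the paragraph case, assuming paragraphs are separated by blank lines. The name `chunk_by_paragraph` is hypothetical.

```python
import re


def chunk_by_paragraph(text):
    # Assumption: one or more blank (or whitespace-only) lines separate paragraphs
    paragraphs = re.split(r"\n\s*\n", text)
    # Trim each paragraph and drop any that are empty
    return [p.strip() for p in paragraphs if p.strip()]


sample = "First paragraph.\n\nSecond paragraph.\n  \nThird."
print(chunk_by_paragraph(sample))
# ['First paragraph.', 'Second paragraph.', 'Third.']
```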

This approach works beautifully when you have guarantees about document structure. For Markdown documents, you can split on section headers:

import re

def chunk_by_section(document_text):
    # Split at each level-2 header; the "## " marker is removed, the title text is kept
    pattern = r'\n## '
    return re.split(pattern, document_text)

The major limitation is that many documents don't have consistent structure. Plain text files, PDFs, and user-uploaded documents might not have clear structural markers to split on, in which case the whole document comes back as a single chunk.
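
One way to soften this limitation is to split on headers first and fall back to fixed-size slices for anything still too long. This is a sketch rather than a standard recipe: the name `chunk_with_fallback` and the `max_chars` limit are hypothetical, and it uses a lookahead pattern so the header marker stays attached to its section.

```python
import re


def chunk_with_fallback(text, max_chars=150):
    # Hypothetical helper; max_chars is an assumed size limit
    # The lookahead splits before "## " without consuming the marker
    sections = re.split(r"\n(?=## )", text)
    chunks = []
    for section in sections:
        # Short sections stay whole; long ones are cut into fixed-size slices
        for i in range(0, len(section), max_chars):
            chunks.append(section[i:i + max_chars])
    return chunks


markdown_doc = "# Report\n## A\nalpha\n## B\nbeta"
print(chunk_with_fallback(markdown_doc))
# ['# Report', '## A\nalpha', '## B\nbeta']

headerless_doc = "x" * 400
print([len(chunk) for chunk in chunk_with_fallback(headerless_doc)])
# [150, 150, 100]
```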

Semantic-Based Chunking

Semantic-based chunking is the most sophisticated approach. It analyzes the meaning of sentences and the relationships between them to group related content together. This typically involves:
- Breaking text into sentences
- Using NLP techniques to measure semantic similarity
- Grouping related sentences into coherent chunks

While this can produce the highest-quality chunks, it's computationally expensive and more complex to implement. For most applications, the simpler approaches work well enough.
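
The three steps above can be sketched as follows. To stay self-contained, the sketch swaps in cosine similarity over word counts, which measures shared vocabulary rather than meaning; a real system would more likely compare sentence embeddings. The function names, the 0.2 threshold, and the sample text are hypothetical.

```python
import math
import re
from collections import Counter


def vectorize(sentence):
    # Assumption: word counts stand in for a real sentence embedding
    return Counter(re.findall(r"[a-z0-9]+", sentence.lower()))


def cosine(a, b):
    # Counter returns 0 for missing words, so only shared words contribute
    dot = sum(a[word] * b[word] for word in a)
    norm_a = math.sqrt(sum(v * v for v in a.values()))
    norm_b = math.sqrt(sum(v * v for v in b.values()))
    return dot / (norm_a * norm_b) if norm_a and norm_b else 0.0


def chunk_by_similarity(text, threshold=0.2):
    # Step 1: break the text into sentences
    sentences = [s for s in re.split(r"(?<=[.!?])\s+", text.strip()) if s]
    if not sentences:
        return []
    groups = [[sentences[0]]]
    for previous, current in zip(sentences, sentences[1:]):
        # Step 2: measure similarity between neighboring sentences
        similarity = cosine(vectorize(previous), vectorize(current))
        # Step 3: extend the current group, or start a new one when similarity drops
        if similarity >= threshold:
            groups[-1].append(current)
        else:
            groups.append([current])
    return [" ".join(group) for group in groups]


sample = (
    "Patients caught a virus. Doctors treated patients. "
    "Engineers fixed bugs. Engineers shipped code."
)
for chunk in chunk_by_similarity(sample):
    print(chunk)
# Patients caught a virus. Doctors treated patients.
# Engineers fixed bugs. Engineers shipped code.
```

A higher threshold tends to produce more, smaller chunks, so it would need tuning against your own documents.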
Practical Implementation
Here's a sentence-based chunking function that offers a good middle ground:
def chunk_by_sentence(text, max_sentences_per_chunk=5, overlap_sentences=1):
sentences = re.split(r'(?<=[.!?])\s+', text)
chunks = []
start_idx = 0
while start_idx < len(sentences):
end_idx = min(start_idx + max_sentences_per_chunk, len(sentences))
current_chunk = sentences[start_idx:end_idx]
chunks.append(' '.join(current_chunk))
start_idx += max_sentences_per_chunk - overlap_sentences
if start_idx < 0:
start_idx = 0
return chunksChoosing the Right Strategy
Your choice of chunking strategy depends entirely on your specific use case:
- Consistent document structure: Use structure-based chunking for the cleanest results
- Mixed document types: Sentence-based chunking often works well
- Code or technical content: Character-based chunking is the most reliable of these options, since punctuation in code doesn't mark sentence boundaries
- Unknown document formats: Character-based chunking is your safest bet, since it assumes nothing about the text
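
These guidelines can be sketched as a simple selector. The name `choose_strategy`, the `is_code` flag, and the two detection patterns are hypothetical heuristics, not reliable format detection.

```python
import re


def choose_strategy(text, is_code=False):
    # Assumption: the caller already knows whether the text is code
    if is_code:
        return "character"
    # Assumption: a line starting with "## " signals usable Markdown structure
    if re.search(r"^## ", text, flags=re.MULTILINE):
        return "structure"
    # Assumption: end punctuation followed by whitespace signals prose sentences
    if re.search(r"[.!?]\s", text):
        return "sentence"
    # Unknown format: fall back to the option that assumes the least
    return "character"


print(choose_strategy("# Report\n## Results\nAll good."))  # structure
print(choose_strategy("One sentence. Another one."))  # sentence
print(choose_strategy("x = 1", is_code=True))  # character
```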

Remember that chunking is often an iterative process. Start with a simple approach, test it with your specific documents and use cases, then refine based on the results. The "best" chunking strategy is the one that works reliably for your particular data and requirements.
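
One possible first test is to list phrases a good answer depends on and check how many survive intact inside a single chunk. The helper names, sample text, phrases, and sizes in this sketch are hypothetical, and it checks chunk boundaries only, not retrieval quality.

```python
def chunk_fixed(text, size, overlap):
    # Fixed-size character chunks; assumes 0 <= overlap < size
    step = size - overlap
    # Stopping at len(text) - overlap avoids a final chunk that is only overlap
    starts = range(0, max(len(text) - overlap, 1), step)
    return [text[i:i + size] for i in starts]


def intact_fraction(chunks, phrases):
    # Share of phrases that appear whole in at least one chunk
    found = sum(any(phrase in chunk for chunk in chunks) for phrase in phrases)
    return found / len(phrases)


# Hypothetical document and key phrases
document = "Software Engineering. Engineers fixed 40 bugs this year."
phrases = ["Software Engineering", "fixed 40 bugs"]

for overlap in (0, 10):
    chunks = chunk_fixed(document, size=40, overlap=overlap)
    print(f"overlap={overlap}: {intact_fraction(chunks, phrases)}")
# overlap=0: 0.5
# overlap=10: 1.0
```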