After extracting text chunks from a document, the next step in a RAG pipeline is finding the chunks most relevant to a user's question. This is a search problem: you need to look through all your chunks and identify the ones that relate to what the user is asking.

[Figure: The question "How many bugs did engineers fix this year?" and the chunks feed into a prompt with user_question and report tags.]
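To see where the selected chunks end up, here is a minimal sketch of assembling such a prompt. The user_question and report tag names come from the figure; the build_prompt helper, the exact layout, and the sample chunks are assumptions made for illustration.

```python
# Hypothetical helper: the name and layout are assumptions.
def build_prompt(question, chunks):
    """Place the question and the selected chunks in tagged sections."""
    # Assumption: chunks are separated by a blank line inside the report tags.
    report = "\n\n".join(chunks)
    return (
        f"<user_question>\n{question}\n</user_question>\n"
        f"<report>\n{report}\n</report>"
    )


prompt = build_prompt(
    "How many bugs did engineers fix this year?",
    ["First relevant chunk.", "Second relevant chunk."],  # placeholder chunks
)
print(prompt)
```

Whatever goes into the chunks argument is the only document context the model sees, which is why choosing those chunks well matters.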

The most common approach for finding relevant chunks is semantic search. Unlike traditional keyword search, semantic search uses text embeddings to represent the meaning of both the user's question and each text chunk. This lets the system find conceptually related content even when the exact words don't match.

[Figure: The question "How many bugs did engineers fix this year?" shown above a medical chunk that says "bug" and a software chunk on infection vectors.]
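A rough sketch can show how keyword matching goes wrong on this kind of question. The word-overlap score below is a deliberately naive stand-in for keyword search, and both chunk texts and all function names are made up for illustration.

```python
import re


# Hypothetical helpers implementing a naive word-overlap score.
def keywords(text):
    """Return lowercase words, with one trailing "s" removed as crude stemming."""
    words = re.findall(r"[a-z]+", text.lower())
    return {w[:-1] if w.endswith("s") else w for w in words}


def keyword_score(question, chunk):
    """Count the words shared by the question and the chunk."""
    return len(keywords(question) & keywords(chunk))


question = "How many bugs did engineers fix this year?"

# Made-up chunk texts modeled on the figure.
medical = "Researchers traced the stomach bug to a new virus strain."
software = "The development team patched several infection vectors in the codebase."

print(keyword_score(question, medical))   # 1 (matches on "bug")
print(keyword_score(question, software))  # 0 (no shared words)
```

The medical chunk wins on word overlap even though the software chunk is the one about engineering work. Semantic search is meant to avoid this mistake.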

What Are Text Embeddings?

A text embedding is a numerical representation of the meaning contained in some text. Think of it as converting words and sentences into a format that computers can work with mathematically.

[Figure: An embedding model turns each of "I'm very happy today!", "That movie wasn't great", and "abcd" into a list of numbers.]

Here's how the process works:

  • You feed text into an embedding model
  • The model outputs a long list of numbers (the embedding)
  • Each number ranges from -1 to +1
  • These numbers represent different qualities or features of the input text
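The input and output of these steps can be sketched with a toy function. This is not a real embedding model: it uses feature hashing, so it captures no meaning. It only mimics the shape of the result, a fixed-length list of numbers between -1 and +1. The toy_embed name and the dimension count of 8 are assumptions.

```python
import hashlib
import math


# Hypothetical stand-in for an embedding model (feature hashing, not learned).
def toy_embed(text, dims=8):  # dims=8 is an arbitrary choice for readability
    vec = [0.0] * dims
    for word in text.lower().split():
        digest = hashlib.sha256(word.encode("utf-8")).digest()
        index = digest[0] % dims                     # which slot this word affects
        sign = 1.0 if digest[1] % 2 == 0 else -1.0   # push the slot up or down
        vec[index] += sign
    # Scaling to unit length keeps every value within [-1, 1].
    norm = math.sqrt(sum(v * v for v in vec))
    return [v / norm for v in vec] if norm else vec


for text in ["I'm very happy today!", "That movie wasn't great", "abcd"]:
    print(text, toy_embed(text))
```

Every input produces a list of the same length, however long the text is. That fixed length is what makes two embeddings directly comparable.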

Understanding the Numbers

You can think of each number in an embedding as a "score" for some quality of the input text. There is one important caveat: we don't actually know what each specific number represents.

[Figure: Arrows label individual embedding numbers: how "happy" or "formal" the text is, and how much it mentions fruit, oceans, or driving.]

It helps to imagine that one number represents "how happy the text is" and another "how much the text talks about oceans," but these are only conceptual examples. The embedding model learns its features during training, and they are neither labeled nor directly interpretable.

Despite this opacity, embeddings are useful because texts with similar meanings tend to produce similar lists of numbers, which lets us compare different pieces of text mathematically.
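As a small sketch of what that comparison might look like, the example below uses hand-made three-number vectors with imagined labels (happy, oceans, formal). The values and labels are invented for illustration, and Euclidean distance is just one possible way to compare them.

```python
import math

# Invented vectors; imagined dimensions are [happy, oceans, formal].
cheerful_a = [0.9, 0.0, -0.3]
cheerful_b = [0.8, 0.1, -0.2]
ocean_report = [-0.1, 0.9, 0.6]

# A smaller distance means the two vectors are closer together.
near = math.dist(cheerful_a, cheerful_b)
far = math.dist(cheerful_a, ocean_report)

print(round(near, 2))  # 0.17
print(round(far, 2))   # 1.62
```

The calculation never uses the labels, so it works the same way on real embeddings whose dimensions we can't interpret.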

Embeddings on Vertex AI

Claude can't generate embeddings directly, so you need a specialized embedding model. On Vertex AI, we'll use text-embedding-005.

[Figure: Three inputs, "I'm very happy today!", "That movie wasn't great", and "abcd", each becoming a list of numbers.]

Implementation

To work with embeddings on Vertex AI, you'll need to install the Google GenAI SDK:

```bash
pip install google-genai
```

Here's the basic setup for generating embeddings:

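```python
from google import genai

# vertexai=True sends requests through Vertex AI for the given project.
client = genai.Client(
    project="YOUR_PROJECT_ID",  # replace with your Google Cloud project ID
    location="global",
    vertexai=True,
)


def generate_embedding(text):
    """Return a list of embeddings, each one a list of floats."""
    response = client.models.embed_content(
        model="text-embedding-005",
        contents=text,
    )

    # Return an empty list if the response contains no embeddings.
    if not response.embeddings:
        return []

    # Extract the raw numbers from each embedding object.
    return [e.values for e in response.embeddings]
```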

When you run this function with a single text chunk, you'll get back a list containing one embedding: a list of floating-point numbers representing the semantic meaning of that text. These embeddings form the foundation for semantic search in your RAG system.
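In practice you'll want an embedding for every chunk. Here is a minimal sketch of one way to do that. Since generate_embedding wraps its vectors in an outer list, the helper takes the first element. The embed_chunks helper is hypothetical, and fake_generate_embedding is a stand-in with the same return shape so the example runs without Vertex AI credentials.

```python
# Hypothetical helper: pairs each chunk with its embedding vector.
def embed_chunks(chunks, embed_fn):
    pairs = []
    for chunk in chunks:
        result = embed_fn(chunk)  # a list of vectors, possibly empty
        if result:                # skip chunks that produced no embedding
            pairs.append((chunk, result[0]))
    return pairs


# Stand-in for generate_embedding; the numbers are placeholders.
def fake_generate_embedding(text):
    return [[0.1, -0.2, 0.3]] if text else []


pairs = embed_chunks(["first chunk", "", "second chunk"], fake_generate_embedding)
print(len(pairs))  # 2 (the stand-in returns nothing for the empty chunk)
```

To use the real model, pass generate_embedding in place of the stand-in. Keeping each chunk next to its vector lets you recover the original text once you've found a match.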

The next step is using these embeddings to find the most relevant chunks for a user's question: embed the question with the same model, then compare its embedding with each chunk's embedding to measure similarity.
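As a preview, the sketch below ranks chunks against a question using cosine similarity, a common choice assumed here for illustration. The function names, chunk labels, and two-number vectors are all made up; real vectors would come from the embedding model.

```python
import math


def cosine_similarity(a, b):
    """Cosine of the angle between two nonzero vectors (1.0 = same direction)."""
    dot = sum(x * y for x, y in zip(a, b))
    norm_a = math.sqrt(sum(x * x for x in a))
    norm_b = math.sqrt(sum(y * y for y in b))
    return dot / (norm_a * norm_b)


# Hypothetical helper: returns the k chunks most similar to the question.
def top_chunks(question_vec, chunk_pairs, k=1):
    ranked = sorted(
        chunk_pairs,
        key=lambda pair: cosine_similarity(question_vec, pair[1]),
        reverse=True,  # highest similarity first
    )
    return [chunk for chunk, _ in ranked[:k]]


# Invented vectors standing in for real embeddings.
question_vec = [0.9, 0.1]
chunk_pairs = [
    ("medical chunk", [0.1, 0.9]),
    ("software chunk", [0.8, 0.2]),
]

print(top_chunks(question_vec, chunk_pairs))  # ['software chunk']
```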