When working with Claude's tool calling capabilities, you might notice that Claude can include multiple tool use blocks in a single assistant message. This lets your application run several tools in parallel instead of making a separate request for each one. In practice, however, getting Claude to do this consistently can be challenging.

The Problem with Multiple Tool Calls

Let's say you ask Claude to set two reminders for the same date. Neither reminder depends on the other, so in theory Claude could send back a single response containing two tool use blocks, one for each reminder. In practice, Claude often sends a separate response for each call instead.

The ideal exchange: one assistant message with two set_reminder tool use blocks for Jan 1, one for "Taxes due" and one for "Doctors appointment".
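
A minimal sketch of that ideal exchange, written as plain dictionaries in the tool_use / tool_result block shape. The block IDs, the set_reminder parameter names (content, date), and the result text are assumptions made up for illustration.

```python
# Hypothetical IDs and set_reminder parameters (content, date), for illustration only.
assistant_message = {
    "role": "assistant",
    "content": [
        {
            "type": "tool_use",
            "id": "toolu_example_1",
            "name": "set_reminder",
            "input": {"content": "Taxes due", "date": "Jan 1"},
        },
        {
            "type": "tool_use",
            "id": "toolu_example_2",
            "name": "set_reminder",
            "input": {"content": "Doctors appointment", "date": "Jan 1"},
        },
    ],
}

# Pick out the tool use blocks, since a message may also contain text blocks.
tool_uses = [b for b in assistant_message["content"] if b["type"] == "tool_use"]

# Answer every tool use block in one user message, matched by ID.
user_reply = {
    "role": "user",
    "content": [
        {
            "type": "tool_result",
            "tool_use_id": block["id"],
            "content": f"Reminder set: {block['input']['content']}",  # assumed result text
        }
        for block in tool_uses
    ],
}
```

Each tool_result carries the ID of the tool use block it answers, which is how Claude pairs results with calls when there are several in one message.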

What typically happens is that Claude makes the first tool call, waits for the result, and then makes the second tool call in a follow-up message. That adds an extra round trip for two operations that could have been requested together.
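
To make the extra back-and-forth concrete, here is a simplified sketch of the two possible conversations. The transcripts are hypothetical summaries rather than real API payloads, and the count assumes each assistant message costs one request from your server.

```python
# Hypothetical transcripts as (role, summary) pairs, not real API payloads.
one_at_a_time = [
    ("user", "Set two reminders for Jan 1"),
    ("assistant", "tool_use: set_reminder (Taxes due)"),
    ("user", "tool_result for the first reminder"),
    ("assistant", "tool_use: set_reminder (Doctors appointment)"),
    ("user", "tool_result for the second reminder"),
    ("assistant", "Both reminders are set."),
]

both_at_once = [
    ("user", "Set two reminders for Jan 1"),
    ("assistant", "tool_use: set_reminder (twice, in one message)"),
    ("user", "tool_result for both reminders"),
    ("assistant", "Both reminders are set."),
]


def count_requests(transcript):
    """Assume each assistant message required one request to Claude."""
    return sum(1 for role, _ in transcript if role == "assistant")


print(count_requests(one_at_a_time))  # 3
print(count_requests(both_at_once))   # 2
```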

The Batch Tool Solution

The solution is to implement a "batch tool": a special tool whose input is a list of other tool calls. This is essentially a workaround. Claude still makes only one tool call, but that call carries several invocations at once.

Claude answers the two-reminder request from our server with one batch_tool call: set_reminder for "Dr appt" and "Taxes due".

Here's how it works:

  • You define a batch tool schema that tells Claude it can run multiple other tools in parallel
  • Instead of calling tools directly, Claude calls the batch tool with a list of tool invocations
  • Your code processes this list and executes each tool call
  • You return the combined results back to Claude
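
The last three steps can be sketched end to end as follows. The batch call is hard-coded in place of a real response from Claude, and its ID, the set_reminder stub, its parameters (content, date), the date value, and the TOOLS lookup are all assumptions for illustration.

```python
import json


def set_reminder(content, date):
    """Hypothetical stub standing in for the real tool."""
    return f"Reminder set for {date}: {content}"


TOOLS = {"set_reminder": set_reminder}  # hypothetical name-to-function lookup

# Claude calls the batch tool with a list of invocations (hard-coded example).
batch_call = {
    "type": "tool_use",
    "id": "toolu_example_batch",  # made-up ID
    "name": "batch_tool",
    "input": {
        "invocations": [
            {"name": "set_reminder", "arguments": {"content": "Dr appt", "date": "Jan 1"}},
            {"name": "set_reminder", "arguments": {"content": "Taxes due", "date": "Jan 1"}},
        ]
    },
}

# Your code executes each invocation and collects the outputs.
outputs = [
    {"tool_name": inv["name"], "output": TOOLS[inv["name"]](**inv["arguments"])}
    for inv in batch_call["input"]["invocations"]
]

# The combined outputs go back as one tool_result, serialized to a JSON string.
user_reply = {
    "role": "user",
    "content": [
        {
            "type": "tool_result",
            "tool_use_id": batch_call["id"],
            "content": json.dumps(outputs),
        }
    ],
}
```

Because Claude sent one tool use block, it gets one tool_result back, however many invocations the batch contained.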

Implementing the Batch Tool Schema

The batch tool schema defines how Claude should structure its requests when it wants to run multiple tools:

python
batch_tool_schema = {
    "name": "batch_tool",
    "description": "Invoke multiple other tool calls simultaneously",
    "input_schema": {
        "type": "object",
        "properties": {
            "invocations": {
                "type": "array",
                "description": "The tool calls to invoke",
                "items": {
                    "type": "object",
                    "properties": {
                        "name": {
                            "type": "string",
                            "description": "The name of the tool to invoke"
                        },
                        "arguments": {
                            "type": "object",
                            "description": "The arguments to pass to the tool"
                        }
                    }
                }
            }
        }
    }
}
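
The arguments field accepts any object, so this schema says nothing about the parameters each inner tool expects. One way to catch bad invocations early is to check them against the inner tool's own schema. In this sketch, set_reminder_schema, its parameters (content, date), and the missing_arguments helper are all hypothetical.

```python
# Hypothetical schema for an inner tool; the parameter names are assumptions.
set_reminder_schema = {
    "name": "set_reminder",
    "description": "Set a reminder for a given date",
    "input_schema": {
        "type": "object",
        "properties": {
            "content": {"type": "string"},
            "date": {"type": "string"},
        },
        "required": ["content", "date"],
    },
}

SCHEMAS = {schema["name"]: schema for schema in [set_reminder_schema]}


def missing_arguments(invocation):
    """Return the required argument names that this invocation leaves out."""
    schema = SCHEMAS.get(invocation["name"])
    if schema is None:
        raise ValueError(f"Unknown tool: {invocation['name']}")
    required = schema["input_schema"].get("required", [])
    return [key for key in required if key not in invocation["arguments"]]


incomplete = {"name": "set_reminder", "arguments": {"content": "Taxes due"}}
print(missing_arguments(incomplete))  # ['date']
```

This only checks that required keys are present, not their types. For the same reason, the inner tools' schemas should still be sent to Claude alongside batch_tool_schema, since they are where Claude learns each tool's parameters.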

Processing Batch Tool Calls

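When Claude uses the batch tool, you need to process the list of invocations and execute each one. The implementation below runs them one after another, so the savings come from fewer round trips to Claude rather than from concurrent execution: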

python
def run_batch(invocations=[]):
    batch_output = []
    
    for invocation in invocations:
        name = invocation["name"]
        args = invocation["arguments"]
        
        tool_output = run_tool(name, args)
        
        batch_output.append({
            "tool_name": name,
            "output": tool_output
        })
    
    return batch_output
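
If your tools spend most of their time waiting on I/O, you can also execute the invocations concurrently. This is a sketch of one alternative using a thread pool, assuming the invocations are independent and the tools are thread-safe. The run_tool stub, the run_one helper, the error field, and the worker count are assumptions for illustration.

```python
from concurrent.futures import ThreadPoolExecutor


def run_tool(tool_name, tool_input):
    """Hypothetical stub for the real routing function."""
    if tool_name == "set_reminder":
        return f"Reminder set: {tool_input['content']}"
    raise ValueError(f"Unknown tool: {tool_name}")


def run_one(invocation):
    """Run one invocation, reporting a failure instead of aborting the batch."""
    name = invocation["name"]
    try:
        return {"tool_name": name, "output": run_tool(name, invocation["arguments"])}
    except Exception as exc:
        return {"tool_name": name, "error": str(exc)}  # "error" key is an assumption


def run_batch_concurrent(invocations):
    # max_workers=8 is an arbitrary cap; map() returns results in input order.
    with ThreadPoolExecutor(max_workers=8) as pool:
        return list(pool.map(run_one, invocations))


results = run_batch_concurrent([
    {"name": "set_reminder", "arguments": {"content": "Taxes due"}},
    {"name": "missing_tool", "arguments": {}},
])
```

Catching errors per invocation means one failed call doesn't discard the others' results, and Claude can see which call went wrong.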

You'll also need to update your main tool routing function to handle batch tool calls:

python
def run_tool(tool_name, tool_input):
    if tool_name == "get_current_datetime":
        return get_current_datetime(**tool_input)
    elif tool_name == "add_duration_to_datetime":
        return add_duration_to_datetime(**tool_input)
    elif tool_name == "set_reminder":
        return set_reminder(**tool_input)
    elif tool_name == "batch_tool":
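        # tool_input is {"invocations": [...]}
        return run_batch(**tool_input)
    else:
        # Fail loudly instead of silently returning None
        raise ValueError(f"Unknown tool: {tool_name}")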
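
Since run_batch calls run_tool and run_tool calls run_batch, a batch could contain another batch_tool call. If you would rather rule that out, one option is a flag that rejects nesting. In this sketch, the inside_batch parameter, the TOOLS lookup table, and the set_reminder stub are assumptions, not part of the routing function above.

```python
def set_reminder(content, date):
    """Hypothetical stub; parameter names are assumptions."""
    return f"Reminder set for {date}: {content}"


TOOLS = {"set_reminder": set_reminder}  # hypothetical lookup replacing the if/elif chain


def run_tool(tool_name, tool_input, inside_batch=False):
    if tool_name == "batch_tool":
        if inside_batch:
            raise ValueError("Nested batch_tool calls are not allowed")
        # Mark inner calls so a second batch_tool is rejected.
        return [
            {
                "tool_name": inv["name"],
                "output": run_tool(inv["name"], inv["arguments"], inside_batch=True),
            }
            for inv in tool_input["invocations"]
        ]
    if tool_name not in TOOLS:
        raise ValueError(f"Unknown tool: {tool_name}")
    return TOOLS[tool_name](**tool_input)
```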

Results

With the batch tool implemented, Claude is much more likely to group independent operations together. Instead of sending a separate response for each reminder, it tends to request both reminders in a single batch tool call.

The conversation flow becomes much cleaner: one request from the user, one response from Claude with the batch tool call, and one follow-up with all the results. Fewer round trips to Claude mean lower latency.
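
A rough model of the savings, under simplifying assumptions: there are n independent tool calls, every request to Claude takes about the same time t_m, every tool takes about t_t, the batch runs its invocations one after another, and Claude ends with one final text reply. These symbols are introduced here for illustration.

$$
\begin{aligned}
T_{\text{separate}} &\approx (n + 1)\,t_m + n\,t_t \\
T_{\text{batch}} &\approx 2\,t_m + n\,t_t \\
T_{\text{separate}} - T_{\text{batch}} &\approx (n - 1)\,t_m
\end{aligned}
$$

Under this model the savings grow with the number of calls you batch. It is only an estimate, since a larger batch call takes Claude somewhat longer to generate.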

While it might seem like a workaround (and it is), the batch tool pattern is an effective way to encourage Claude to spot operations that don't depend on each other and request them together.