Now that we've covered the basics of RAG, text chunking, and embeddings, let's walk through the complete RAG pipeline step by step. This example follows two text chunks and a user query through every stage so you can see how the pieces fit together.

Step 1: Chunk Your Source Text

First, we take our source document and break it into manageable chunks. For this example, we'll use two simple text sections:

  • Section 1: Medical Research - "This year saw significant strides in our understanding of XDR-47, a 'bug' we have not seen before."
  • Section 2: Software Engineering - "This division dedicated significant effort to studying various infection vectors in our distributed systems"
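To make chunking concrete, here is a minimal sketch that splits a report into one chunk per section. It assumes each section starts with a "## " heading, like the chunk in the Step 6 prompt; the function name chunk_by_section is hypothetical.

```python
import re

# Assumption: each section of the report starts with a "## " heading.
document = """## Section 1: Medical Research
This year saw significant strides in our understanding of XDR-47, a 'bug' we have not seen before.

## Section 2: Software Engineering
This division dedicated significant effort to studying various infection vectors in our distributed systems"""


def chunk_by_section(text):
    """Hypothetical helper: return one chunk per '## ' heading."""
    # The lookahead splits at the newline before a heading, so each
    # heading stays attached to the text that follows it.
    parts = re.split(r"\n(?=## )", text)
    return [part.strip() for part in parts if part.strip()]


chunks = chunk_by_section(document)
print(len(chunks))  # 2
```

Keeping the heading inside each chunk preserves context that can help both retrieval and the final answer.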

Step 2: Generate Embeddings

Next, we convert each text chunk into numerical embeddings. To make this easier to understand, let's imagine we have a perfect embedding model that always returns exactly two numbers, and we know what each number represents:

[Figure: Two text chunks pass through an imaginary embedding model, with arrows marking the medical and software engineering numbers.]

In our imaginary model:

  • First number: How much the text talks about medicine
  • Second number: How much the text talks about software engineering

So our medical research section gets [0.97, 0.34]: very medical, but somewhat software-related because of the word "bug". The software engineering section gets [0.30, 0.97]: very software-focused, but somewhat medical because "infection vectors" has medical connotations.
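Because the model is imaginary, one way to stand it in for code is a plain lookup table holding the numbers from this example. This is only a sketch: the embed function and the table are hypothetical placeholders for a call to a real embedding model.

```python
# Hypothetical stand-in for an embedding model.
# Each vector is [medicine score, software engineering score].
IMAGINARY_EMBEDDINGS = {
    "Medical Research": [0.97, 0.34],
    "Software Engineering": [0.30, 0.97],
}


def embed(section):
    """Hypothetical helper: look up the vector for a known section."""
    return IMAGINARY_EMBEDDINGS[section]


for section in IMAGINARY_EMBEDDINGS:
    medicine, software = embed(section)
    print(f"{section}: medicine={medicine}, software={software}")
```

Real embedding models typically return hundreds or thousands of numbers per chunk, and the individual numbers usually have no human-readable meaning like these two do.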

Normalization

Before the embeddings are stored, they are normalized: each number is divided by the vector's length, so every vector ends up with a magnitude of 1.0. Your embedding API typically handles this automatically, but it's important to know that it happens.

[Figure: Unit circle with medicine and software axes and arrows of length 1.0 to Medical Research and Software Engineering.]

After normalization, the medical research embedding becomes [0.944, 0.331] and the software engineering embedding becomes [0.295, 0.955]. Since both vectors now have length 1.0, we can plot them as points on a unit circle.
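The arithmetic behind those numbers can be sketched in a few lines, assuming "magnitude" means ordinary Euclidean length. The normalize helper is hypothetical; in practice your embedding API would usually do this step for you.

```python
import math


def normalize(vector):
    """Hypothetical helper: scale a nonzero vector to length 1.0."""
    # Assumption: magnitude is Euclidean length (root of the sum of squares).
    magnitude = math.sqrt(sum(x * x for x in vector))
    return [x / magnitude for x in vector]


medical = normalize([0.97, 0.34])
software = normalize([0.30, 0.97])

print([round(x, 3) for x in medical])   # [0.944, 0.331]
print([round(x, 3) for x in software])  # [0.295, 0.955]
```

Normalization changes only the length of a vector, not its direction, so the ratio between the two scores stays the same.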

[Figure: Medical Research embedding "0.944, 0.331" and Software Engineering embedding "0.295, 0.955" feed into a vector database.]

Step 3: Store in Vector Database

The normalized embeddings get stored in a vector database - a specialized database optimized for storing, comparing, and searching through long lists of numbers like our embeddings.
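As a rough picture of what gets stored, here is a tiny in-memory stand-in that keeps each embedding next to the text it came from. InMemoryVectorStore and its add method are hypothetical names, not the API of any real vector database.

```python
class InMemoryVectorStore:
    """Hypothetical stand-in for a vector database."""

    def __init__(self, dimensions):
        self.dimensions = dimensions
        self.records = []  # (embedding, chunk text) pairs

    def add(self, embedding, text):
        # Vectors can only be compared if they have the same length.
        if len(embedding) != self.dimensions:
            raise ValueError("embedding has the wrong number of dimensions")
        self.records.append((embedding, text))


store = InMemoryVectorStore(dimensions=2)
store.add([0.944, 0.331], "Section 1: Medical Research")
store.add([0.295, 0.955], "Section 2: Software Engineering")
print(len(store.records))  # 2
```

Storing the text (or a pointer to it) alongside the vector matters: the search works on numbers, but the prompt needs the original words.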

[Figure: The user question embedded by the imaginary embedding model as 0.1 for the medical field and 0.89 for software engineering.]

At this point, we pause. All the work so far has been preprocessing that happens ahead of time. Now we wait for a user to submit a query.

Step 4: Process User Query

When a user asks a question like "I'm curious about the company. In particular, what did the software engineering dept do this year?", we run their query through the same embedding model.

[Figure: Embed user query stage, with the query embedding annotated "Company kind of medicine related, but focused on software".]

This query gets embedded as [0.1, 0.89] - low medical score, high software engineering score. After normalization, it becomes [0.112, 0.993].
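A simple way to guarantee that queries get the same treatment as chunks is to route both through one function. The sketch below assumes a lookup table in place of the imaginary model; embed_and_normalize is a hypothetical name.

```python
import math

QUERY = (
    "I'm curious about the company. In particular, "
    "what did the software engineering dept do this year?"
)

# Hypothetical stand-in for the embedding model: [medicine, software].
IMAGINARY_EMBEDDINGS = {QUERY: [0.1, 0.89]}


def embed_and_normalize(text):
    """Hypothetical helper, meant to be shared by chunks and queries."""
    vector = IMAGINARY_EMBEDDINGS[text]
    magnitude = math.sqrt(sum(x * x for x in vector))
    return [x / magnitude for x in vector]


query_vector = embed_and_normalize(QUERY)
print([round(x, 3) for x in query_vector])
```

Vectors produced by different embedding models generally aren't comparable, which is why the query has to go through the same model as the chunks.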

Step 5: Find Similar Embeddings

Now we ask the vector database: "Find the stored embedding that's closest to this user query embedding." The database returns the software engineering section because it's the most similar.

[Figure: Unit circle of medicine versus software, where the user query vector lies beside Software Engineering, far from Medical Research.]

But how does the database determine "closest"? In this example, it uses cosine similarity.

Cosine Similarity

The vector database calculates the cosine of the angle between vectors to measure similarity. This gives us a number between -1 and 1:

Cosine similarity slide where the user query vector scores 0.983 with Software Engineering and 0.398 with Medical Research.

  • 1.0 = vectors point in exactly the same direction (very similar)
  • 0.0 = vectors are perpendicular (unrelated)
  • -1.0 = vectors point in opposite directions (very different)

In our example:

  • User query vs Software Engineering: cosine similarity = 0.983 (very similar!)
  • User query vs Medical Research: cosine similarity = 0.398 (less similar)
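Here is a minimal sketch of that comparison: cosine similarity is the dot product divided by the product of the two magnitudes, and the chunk with the highest score wins. The helper name is hypothetical, and the exhaustive scan is an assumption made for clarity; real vector databases often use indexes to avoid comparing against every stored vector.

```python
import math


def cosine_similarity(a, b):
    """Hypothetical helper: cosine of the angle between nonzero vectors."""
    dot = sum(x * y for x, y in zip(a, b))
    magnitude_a = math.sqrt(sum(x * x for x in a))
    magnitude_b = math.sqrt(sum(y * y for y in b))
    return dot / (magnitude_a * magnitude_b)


query = [0.1, 0.89]
chunks = {
    "Medical Research": [0.97, 0.34],
    "Software Engineering": [0.30, 0.97],
}

# Assumption: an exhaustive scan that scores every stored chunk.
scores = {name: cosine_similarity(query, vec) for name, vec in chunks.items()}
best = max(scores, key=scores.get)
print(best)  # Software Engineering
```

When the vectors are already normalized, both magnitudes are 1.0 and cosine similarity reduces to a plain dot product, which is one reason normalization is useful.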

Cosine Distance

You'll often see "cosine distance" in vector database documentation. This is simply 1 - cosine similarity, which flips the scale so that smaller numbers mean more similar:

  • 0.0 = same direction (very similar)
  • 1.0 = perpendicular (unrelated)
  • 2.0 = opposite directions (very different)
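A quick sketch can confirm those three reference points using simple unit vectors chosen for illustration. The cosine_distance name is hypothetical.

```python
import math


def cosine_distance(a, b):
    """Hypothetical helper: 1 - cosine similarity, for nonzero vectors."""
    dot = sum(x * y for x, y in zip(a, b))
    magnitude_a = math.sqrt(sum(x * x for x in a))
    magnitude_b = math.sqrt(sum(y * y for y in b))
    return 1 - dot / (magnitude_a * magnitude_b)


# Illustrative unit vectors, not embeddings from the example.
same = cosine_distance([1.0, 0.0], [1.0, 0.0])
perpendicular = cosine_distance([1.0, 0.0], [0.0, 1.0])
opposite = cosine_distance([1.0, 0.0], [-1.0, 0.0])
print(same, perpendicular, opposite)  # 0.0 1.0 2.0
```

If your database reports distance rather than similarity, the best match is the lowest score instead of the highest.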

Step 6: Build the Final Prompt

Finally, we combine the user's question and the most relevant text chunk (the software engineering section) into a prompt for Claude. This prompt uses a different software engineering question, "How many bugs did engineers fix this year?", with the same chunk:

[Figure: The question "How many bugs did engineers fix this year?" and the software engineering chunk feeding the prompt for Claude.]

Answer the user's question about the financial document.

<user_question>
How many bugs did engineers fix this year?
</user_question>

<report>
## Section 2: Software Engineering
This division dedicated significant effort to studying various infection vectors in our distributed systems
</report>
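In code, this step can be as small as filling in a template. The sketch below reuses the wording and tags of the prompt above; build_prompt is a hypothetical helper name.

```python
def build_prompt(question, chunk):
    """Hypothetical helper: wrap the question and chunk in labeled tags."""
    return (
        "Answer the user's question about the financial document.\n\n"
        f"<user_question>\n{question}\n</user_question>\n\n"
        f"<report>\n{chunk}\n</report>"
    )


prompt = build_prompt(
    "How many bugs did engineers fix this year?",
    "## Section 2: Software Engineering\n"
    "This division dedicated significant effort to studying various "
    "infection vectors in our distributed systems",
)
print(prompt)
```

The tags keep the user's words clearly separated from the retrieved document text.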

And that's the complete RAG pipeline! The system successfully found the most relevant context for the user's software engineering question and provided it to Claude for generating an informed response.

Steps 1 through 3 run ahead of time, while Steps 4 through 6 run automatically every time a user submits a query. This lets Claude answer questions based on your specific documents rather than just its general training knowledge.
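Putting the six steps together, here is one possible end-to-end sketch. It assumes a lookup table in place of the embedding model and a Python list in place of the vector database, all helper names are hypothetical, and it stops at building the prompt rather than sending it to Claude.

```python
import math

MEDICAL = (
    "## Section 1: Medical Research\n"
    "This year saw significant strides in our understanding of XDR-47, "
    "a 'bug' we have not seen before."
)
SOFTWARE = (
    "## Section 2: Software Engineering\n"
    "This division dedicated significant effort to studying various "
    "infection vectors in our distributed systems"
)
QUERY = (
    "I'm curious about the company. In particular, "
    "what did the software engineering dept do this year?"
)

# Hypothetical stand-in for the embedding model: [medicine, software].
IMAGINARY_EMBEDDINGS = {
    MEDICAL: [0.97, 0.34],
    SOFTWARE: [0.30, 0.97],
    QUERY: [0.1, 0.89],
}


def embed(text):
    """Hypothetical helper: look up a vector and normalize it."""
    vector = IMAGINARY_EMBEDDINGS[text]
    magnitude = math.sqrt(sum(x * x for x in vector))
    return [x / magnitude for x in vector]


# Steps 1-3 (ahead of time): embed the already-chunked text and store it.
index = [(embed(chunk), chunk) for chunk in (MEDICAL, SOFTWARE)]


def prompt_for(question):
    """Hypothetical helper for Steps 4-6, run once per query."""
    query_vector = embed(question)
    # For unit vectors, the dot product equals the cosine similarity.
    _, best_chunk = max(
        index,
        key=lambda record: sum(q * x for q, x in zip(query_vector, record[0])),
    )
    return (
        "Answer the user's question about the financial document.\n\n"
        f"<user_question>\n{question}\n</user_question>\n\n"
        f"<report>\n{best_chunk}\n</report>"
    )


prompt = prompt_for(QUERY)
print(prompt)
```

The index is built once and reused, so each new question only costs one embedding call and one search.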