When building MCP servers, you need a way to test your functionality without connecting to a full application. The Python MCP SDK includes a built-in browser-based inspector that lets you debug and test your server in real-time.

Starting the Inspector

First, make sure your Python environment is activated (check your project's README for the exact command). Then run the inspector with:

```bash
mcp dev mcp_server.py
```

This starts a development server and gives you a local URL (typically on port 6277) to access the inspector in your browser.

[Screenshot: terminal output showing the proxy server listening on port 6277 and "MCP Inspector is up and running at http://127.0.0.1:6274".]
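
If the page doesn't load, it helps to know which of the two ports is actually accepting connections. Here is a minimal sketch, assuming the ports 6277 and 6274 from the terminal output above; your setup (or a newer inspector version) may use different ones. The is_listening helper is hypothetical and not part of the MCP SDK.

```python
import socket

# Assumption: the ports from the terminal output above; yours may differ.
PORTS = {"proxy server": 6277, "inspector UI": 6274}


def is_listening(port: int, host: str = "127.0.0.1", timeout: float = 0.5) -> bool:
    """Hypothetical helper: True if a TCP connection to host:port succeeds."""
    try:
        with socket.create_connection((host, port), timeout=timeout):
            return True
    except OSError:
        # Refused connections and timeouts are both subclasses of OSError.
        return False


if __name__ == "__main__":
    for label, port in PORTS.items():
        status = "listening" if is_listening(port) else "not reachable"
        print(f"{label} (port {port}): {status}")
```

Run it in a second terminal while mcp dev is still running. It only shows that something is listening on each port, not that the listener is the inspector.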

Using the Inspector Interface

The screenshots here and the video show version 1 of the inspector, but mcp dev now starts version 2, which needs Node.js 22.19 or later. Three things differ in version 2: you turn on the switch on your server's card instead of clicking "Connect", the Tools tab lists your tools without a "List Tools" button, and "Run Tool" is called "Execute Tool".
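
You can confirm the Node.js requirement before starting the inspector. This is a rough sketch, assuming node is on your PATH and that node --version prints a string such as "v22.19.0"; the helper names are hypothetical.

```python
import shutil
import subprocess

MIN_NODE = (22, 19)  # Minimum (major, minor) for inspector version 2


def parse_node_version(text: str) -> tuple[int, int]:
    """Hypothetical helper: turn output like 'v22.19.0' into (22, 19)."""
    major, minor = text.strip().lstrip("v").split(".")[:2]
    return int(major), int(minor)


def is_supported(version_text: str) -> bool:
    """Hypothetical helper: compare (major, minor) tuples element by element."""
    return parse_node_version(version_text) >= MIN_NODE


if __name__ == "__main__":
    node = shutil.which("node")  # Assumption: node is on PATH
    if node is None:
        print("Node.js was not found on PATH")
    else:
        output = subprocess.run(
            [node, "--version"], capture_output=True, text=True, check=True
        ).stdout
        verdict = "new enough" if is_supported(output) else "too old"
        print(f"Node.js {output.strip()} is {verdict}")
```

Comparing integer tuples matters here: treated as a decimal number, 22.9 would look newer than 22.19, even though it is the older release.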

[Screenshot: the MCP inspector before connecting, with standard input/output transport, a "Connect" button, and status "Disconnected".]

After clicking "Connect" to start your MCP server, you'll see a navigation bar with sections for:

  • Resources
  • Prompts
  • Tools
  • Other server capabilities

Testing Your Tools

The Tools section is where you'll spend most of your debugging time. Click "List Tools" to see all the tools your server provides.

[Screenshot: MCP Inspector Tools tab after clicking "List Tools", listing read_doc_contents and edit_document with a description of each.]
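
The names and descriptions in that list come from how the server registers its tools. Below is a minimal sketch of a server that could produce a similar list, not the actual mcp_server.py used here. It assumes an in-memory document store with placeholder text, a hypothetical server name "DocumentMCP", and an SDK version that provides FastMCP at mcp.server.fastmcp (the import path may differ in yours).

```python
# Assumption: documents live in memory, and this text is a placeholder.
docs = {"deposition.md": "This deposition covers placeholder text."}


def read_doc_contents(doc_id: str) -> str:
    """Read a document and return its contents as a string."""
    if doc_id not in docs:
        raise ValueError(f"Document {doc_id} not found")
    return docs[doc_id]


def edit_document(doc_id: str, old_str: str, new_str: str) -> None:
    """Edit a document by replacing old_str with new_str."""
    if doc_id not in docs:
        raise ValueError(f"Document {doc_id} not found")
    docs[doc_id] = docs[doc_id].replace(old_str, new_str)


try:
    # Assumption: this import path matches your installed SDK version.
    from mcp.server.fastmcp import FastMCP
except ImportError:
    FastMCP = None  # The plain functions above still work without the SDK.

if FastMCP is not None:
    mcp = FastMCP("DocumentMCP")  # Hypothetical server name
    # Each function name becomes the tool name, its docstring the description.
    mcp.add_tool(read_doc_contents)
    mcp.add_tool(edit_document)
```

The typed parameters (doc_id, old_str, new_str) end up in each tool's input schema, which is what the inspector uses to build its input fields.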

When you select a tool, the right panel shows its details and provides input fields for testing. For example, to test the read_doc_contents tool:

  1. Select the tool from the list
  2. Enter a document ID (like "deposition.md")
  3. Click "Run Tool"
  4. Check that the Tool Result shows "Success" and that the output is the document text you expected

[Screenshot: MCP Inspector Tools tab listing the read_doc_contents and edit_document tools, with a doc_id field and Run Tool button.]
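
Running a tool corresponds to a JSON-RPC tools/call request in the MCP protocol. The steps above can be sketched at the message level as follows. This is a simplified sketch that skips the initialization handshake; the helper names are hypothetical, and the sample reply is hand-written rather than captured from a real server.

```python
import json


def tool_call_request(request_id: int, name: str, arguments: dict) -> str:
    """Hypothetical helper: build one newline-terminated tools/call message."""
    message = {
        "jsonrpc": "2.0",
        "id": request_id,
        "method": "tools/call",
        "params": {"name": name, "arguments": arguments},
    }
    # The stdio transport sends one JSON message per line.
    return json.dumps(message) + "\n"


def read_tool_result(line: str) -> tuple[bool, str]:
    """Hypothetical helper: return (succeeded, text) for a tools/call reply."""
    response = json.loads(line)
    if "error" in response:
        # Protocol-level failure reported as a JSON-RPC error object.
        return False, response["error"]["message"]
    result = response["result"]
    text = "".join(
        item["text"] for item in result["content"] if item["type"] == "text"
    )
    # A failure inside the tool is flagged on the result with isError.
    return not result.get("isError", False), text


request = tool_call_request(1, "read_doc_contents", {"doc_id": "deposition.md"})

# Assumption: hand-written reply with placeholder text, for illustration only.
sample_reply = json.dumps({
    "jsonrpc": "2.0",
    "id": 1,
    "result": {
        "content": [{"type": "text", "text": "placeholder text"}],
        "isError": False,
    },
})
print(read_tool_result(sample_reply))  # (True, 'placeholder text')
```

Step 4 covers two separate checks: the call can succeed and still return the wrong text, so look at both the status and the content.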

Testing Tool Interactions

You can run several tools in sequence to verify that they work together correctly. For instance, use the edit_document tool to modify a document's content:

[Screenshot: MCP Inspector edit_document form with doc_id deposition.md, old_str "This" and new_str "A report", and Tool Result: Success.]

Run the read_doc_contents tool again with the same document ID to confirm your changes were applied:

[Screenshot: MCP Inspector running read_doc_contents on "deposition.md", showing Tool Result: Success and text starting "A report deposition covers".]
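
The second read sees the edit because both tools operate on the same document state. Here is a small sketch of that edit-then-read sequence, assuming the server keeps documents in an in-memory dictionary and edits them with a plain string replacement. The call_tool dispatcher is a hypothetical stand-in for the inspector, and the text after "This deposition covers" is a placeholder.

```python
# Assumption: shared in-memory state; the end of the text is a placeholder.
docs = {"deposition.md": "This deposition covers placeholder text."}


def read_doc_contents(doc_id: str) -> str:
    return docs[doc_id]


def edit_document(doc_id: str, old_str: str, new_str: str) -> None:
    docs[doc_id] = docs[doc_id].replace(old_str, new_str)


TOOLS = {"read_doc_contents": read_doc_contents, "edit_document": edit_document}


def call_tool(name: str, arguments: dict):
    """Hypothetical stand-in for running a tool from the inspector."""
    return TOOLS[name](**arguments)


before = call_tool("read_doc_contents", {"doc_id": "deposition.md"})
call_tool(
    "edit_document",
    {"doc_id": "deposition.md", "old_str": "This", "new_str": "A report"},
)
after = call_tool("read_doc_contents", {"doc_id": "deposition.md"})

print(before)  # This deposition covers placeholder text.
print(after)   # A report deposition covers placeholder text.
```

With in-memory storage like this, edits last only as long as the server process, so restarting the server restores the original text.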

Development Workflow

The inspector creates an efficient development loop:

  • Make changes to your MCP server code
  • Test individual tools with various inputs
  • Verify tool interactions work as expected
  • Debug issues without needing a full application setup
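
When testing with various inputs, edge cases are often where the bugs are. The sketch below lists a few inputs you might try against edit_document, assuming it raises an error for unknown IDs and otherwise does a plain string replacement. The document text, the missing.md ID, and the run_case helper are hypothetical.

```python
ORIGINAL = "This deposition covers placeholder text."  # Placeholder content


def run_case(doc_id: str, old_str: str, new_str: str) -> str:
    """Hypothetical helper: run one edit on fresh state and classify the outcome."""
    docs = {"deposition.md": ORIGINAL}
    if doc_id not in docs:
        return "error"
    # Assumption: edit_document uses a plain str.replace.
    docs[doc_id] = docs[doc_id].replace(old_str, new_str)
    return "unchanged" if docs[doc_id] == ORIGINAL else "changed"


CASES = {
    "normal edit": ("deposition.md", "This", "A report"),
    "unknown doc_id": ("missing.md", "This", "A report"),
    "old_str not found": ("deposition.md", "Absent", "A report"),
    "empty old_str": ("deposition.md", "", "-"),
}

outcomes = {label: run_case(*args) for label, args in CASES.items()}
for label, outcome in outcomes.items():
    print(f"{label}: {outcome}")
```

Under these assumptions, an old_str that isn't found raises no error and leaves the text unchanged, and an empty old_str inserts new_str around every character. Both calls complete without an error, which is why reading the document back is worth the extra step.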

This browser-based testing environment is a core part of MCP server development. It saves time by letting you catch issues early and verify each tool's behavior before you integrate the server with Claude or other applications.