Claude includes a built-in web search tool that lets it look up current or specialized information on the internet to answer user questions. Unlike custom tools, where you write the implementation yourself, web search runs entirely on the server side. You only need to provide a short schema to enable it.

For example, our server asks Claude about the latest developments in quantum computing. Claude searches the web and builds its answer from three results.

Setting Up the Web Search Tool

To use the web search tool, you create a schema object with these required fields:

python
web_search_schema = {
    "type": "web_search_20250305",  # versioned identifier of the built-in tool
    "name": "web_search",
    "max_uses": 5,  # at most five searches per request
}

The max_uses field caps how many searches Claude can perform in a single request. Claude may run follow-up searches based on its initial results, so the cap keeps one question from triggering an excessive number of searches.
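
One way to tune max_uses is to check how many searches a response actually attempted. Here is a minimal sketch, assuming the response content is available as plain dictionaries and that each search appears as a block of type "server_tool_use". The helper name and the sample blocks are hypothetical.

```python
def summarize_search_usage(content, max_uses):
    """Hypothetical helper: count searches and report whether the cap was reached."""
    # Assumption: each search attempt is a "server_tool_use" block named "web_search".
    attempted = sum(
        1
        for block in content
        if block["type"] == "server_tool_use" and block.get("name") == "web_search"
    )
    return {"attempted": attempted, "reached_cap": attempted >= max_uses}


# Made-up response content: an initial search plus one follow-up search.
sample_content = [
    {"type": "text", "text": "Let me look that up."},
    {"type": "server_tool_use", "name": "web_search", "input": {"query": "first"}},
    {"type": "server_tool_use", "name": "web_search", "input": {"query": "follow-up"}},
]

print(summarize_search_usage(sample_content, max_uses=5))
```

If responses often reach the cap, the limit may be cutting research short. If they rarely come close, a lower value is probably safe.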

How It Works

When you include the web search schema in your tools list, Claude decides on its own whether a question calls for a search. For example, asking "What's the best exercise for gaining leg muscle?" might prompt it to search for current fitness research.
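
To show where the schema goes, here is a small sketch that assembles the request parameters for that question. The build_request helper, the model ID, and the max_tokens value are placeholders you would replace with your own.

```python
web_search_schema = {
    "type": "web_search_20250305",
    "name": "web_search",
    "max_uses": 5,
}


def build_request(question, model, tools):
    """Hypothetical helper: collect the parameters for one Messages API call."""
    return {
        "model": model,
        "max_tokens": 1024,  # placeholder value, adjust to your needs
        "messages": [{"role": "user", "content": question}],
        # Listing the schema makes search available; Claude chooses whether to use it.
        "tools": tools,
    }


request = build_request(
    "What's the best exercise for gaining leg muscle?",
    model="your-model-id",  # placeholder, not a real model name
    tools=[web_search_schema],
)
```

With the Anthropic Python SDK, you could then send it with client.messages.create(**request). There is no search function for you to write or call, because the search runs on the server.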

The response contains several types of blocks, some nested inside others:

  • TextBlock - Claude's text, both its explanation of what it's doing and its answer
  • ServerToolUseBlock - The exact search query Claude used
  • WebSearchToolResultBlock - The container for one search's results
  • WebSearchResultBlock - A single result with its title and URL, nested inside a WebSearchToolResultBlock
  • CitationsWebSearchResultLocation - A quoted source passage attached to a TextBlock to support Claude's statement
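
A short walk over the content makes the relationship between these blocks easier to see. This sketch assumes dictionary versions of the blocks with type strings such as "server_tool_use" and "web_search_tool_result", so check the field names against the API reference. The outline_response helper and all sample data are hypothetical.

```python
def outline_response(content):
    """Hypothetical helper: summarize each block as one line of text."""
    lines = []
    for block in content:
        kind = block["type"]
        if kind == "text":
            lines.append(f"text: {block['text']}")
            # Citations hang off text blocks and may be absent.
            for citation in block.get("citations") or []:
                lines.append(f"  cites: {citation['url']}")
        elif kind == "server_tool_use":
            lines.append(f"query: {block['input']['query']}")
        elif kind == "web_search_tool_result":
            results = block["content"]
            # Assumption: a failed search holds an error object instead of a list.
            if not isinstance(results, list):
                lines.append("  search failed")
                continue
            for result in results:
                lines.append(f"  result: {result['title']} ({result['url']})")
    return lines


# Made-up sample data with placeholder titles and URLs.
sample_content = [
    {"type": "server_tool_use", "input": {"query": "leg muscle exercise"}},
    {
        "type": "web_search_tool_result",
        "content": [{"title": "Sample page", "url": "https://example.com/a"}],
    },
    {
        "type": "text",
        "text": "Sample answer.",
        "citations": [{"url": "https://example.com/a", "cited_text": "Sample quote."}],
    },
]

print("\n".join(outline_response(sample_content)))
```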

Restricting Search Domains

You can limit searches to specific domains using the allowed_domains field. This is particularly useful when you want authoritative sources:

python
web_search_schema = {
    "type": "web_search_20250305",
    "name": "web_search",
    "max_uses": 5,
    "allowed_domains": ["nih.gov"],  # only return results from this domain
}

With this setting, Claude's results come only from the domains you list, such as a government health site, rather than from fitness blogs of uncertain reliability.
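
The filtering happens on the server, but you may still want a test that confirms returned URLs match your list. The sketch below assumes that an allowed domain also covers its subdomains. The is_allowed helper is hypothetical and is not how the API itself filters results.

```python
from urllib.parse import urlparse


def is_allowed(url, allowed_domains):
    """Hypothetical check: does this URL's host fall under an allowed domain?"""
    host = urlparse(url).hostname or ""
    # Assumption: subdomains count as matches. The leading dot stops a
    # lookalike host such as "notnih.gov" from matching "nih.gov".
    return any(
        host == domain or host.endswith("." + domain) for domain in allowed_domains
    )


allowed = ["nih.gov"]
print(is_allowed("https://www.nih.gov/", allowed))       # True
print(is_allowed("https://notnih.gov/", allowed))        # False
print(is_allowed("https://example.com/blog", allowed))   # False
```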

Rendering Search Results

The response structure is designed for rich UI rendering. You typically:

  • Display text blocks as regular content
  • Show web search results as a reference list at the top
  • Render citations inline with links back to source material
  • Highlight cited text to show how Claude supports its statements

Rendering the response this way lets users check Claude's sources and see the evidence behind each claim, which gives them a concrete reason to trust the answer.
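
Those rendering steps could be sketched as a function that produces HTML. It assumes dictionary blocks where results carry url and title fields and citations carry url and cited_text fields. The render_html helper, the markup choices, and the sample data are illustrative.

```python
from html import escape


def render_html(content):
    """Hypothetical renderer: reference list first, then text with citations."""
    references = {}  # maps URL to title, which also removes duplicate results
    body = []
    for block in content:
        if block["type"] == "web_search_tool_result":
            # Assumption: only successful searches hold a list of results.
            if isinstance(block["content"], list):
                for result in block["content"]:
                    references.setdefault(result["url"], result["title"])
        elif block["type"] == "text":
            body.append(escape(block["text"]))
            for citation in block.get("citations") or []:
                url = escape(citation["url"])
                quote = escape(citation["cited_text"])
                # Inline link to the source, followed by the highlighted passage.
                body.append(f' <a href="{url}">[source]</a> <mark>{quote}</mark>')
    items = "".join(
        f'<li><a href="{escape(url)}">{escape(title)}</a></li>'
        for url, title in references.items()
    )
    return f"<ol>{items}</ol><p>{''.join(body)}</p>"


# Made-up sample data with placeholder text and URLs.
sample_content = [
    {
        "type": "web_search_tool_result",
        "content": [{"title": "Sample page", "url": "https://example.com/a"}],
    },
    {
        "type": "text",
        "text": "Sample answer.",
        "citations": [{"url": "https://example.com/a", "cited_text": "A & B"}],
    },
]

print(render_html(sample_content))
```

Titles and quotes come from arbitrary web pages, so the sketch escapes them before inserting them into HTML. Escaping does not validate URL schemes, so a real UI would likely also accept only http and https links.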