When building AI applications with Claude, you'll often need to give it access to real-time information or the ability to perform actions. This is where tool functions come in: they're Python functions that Claude can ask your application to run when it needs additional data to help a user.

[Image: three gaps to fill. Claude needs to know the current date and time, Claude isn't perfect at date and time addition, and we need a way to set a reminder.]

The image above motivates the three tools we'll be implementing: getting the current date and time, adding a duration to a date, and setting reminders. Let's start with the first one.

What Are Tool Functions?

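A tool function is a plain Python function that your application runs when Claude determines it needs extra information to complete a task. Claude doesn't execute the function itself: it asks for a tool by name and supplies the arguments, and your code makes the call and sends back the result. For example, if a user asks "What time is it?", Claude would request your date/time tool to get the current time.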
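
To make the "What time is it?" case concrete, here is a minimal sketch of the application side. The names get_current_time, TOOLS, and run_tool are hypothetical, and the request dictionary is a simplified stand-in for what Claude would send.

```python
from datetime import datetime


def get_current_time():
    """Hypothetical tool: return the current local time as HH:MM."""
    return datetime.now().strftime("%H:%M")


# Hypothetical registry mapping tool names to plain Python functions
TOOLS = {"get_current_time": get_current_time}


def run_tool(name, arguments):
    """Hypothetical helper: look up the requested tool and call it."""
    if name not in TOOLS:
        raise ValueError(f"Unknown tool: {name}")
    return TOOLS[name](**arguments)


# Simplified stand-in (assumption) for a tool request from Claude
request = {"name": "get_current_time", "input": {}}
print(run_tool(request["name"], request["input"]))
```

The tool itself contains nothing specific to Claude, so you can call and test it like any other function.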

[Image: the get_weather function, which raises a ValueError if location is empty, then calls a weather API and returns JSON.]

The image above shows an example of a weather tool function. Notice how it validates its input and provides a clear error message. These are key practices we'll follow.
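
In code, a function like get_weather might look roughly like this minimal sketch. The API URL, the location query parameter, the timeout, and the use of urllib are assumptions for illustration; a real weather service will have its own endpoint and will often require an API key.

```python
import json
import urllib.parse
import urllib.request

# Hypothetical endpoint: replace with your weather provider's URL
WEATHER_API_URL = "https://api.example.com/weather"


def get_weather(location):
    """Return the weather API's JSON response for the given location."""
    # Validate before making any network call
    if not location:
        raise ValueError("Location cannot be empty")

    # The "location" parameter name and 10-second timeout are assumptions
    query = urllib.parse.urlencode({"location": location})
    url = f"{WEATHER_API_URL}?{query}"
    with urllib.request.urlopen(url, timeout=10) as response:
        return json.load(response)
```

Checking the input first means a bad call fails immediately with a readable message instead of an obscure error from the weather service.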

Best Practices for Tool Functions

When writing tool functions, keep these guidelines in mind:

  • Use descriptive names: Both your function name and parameter names should clearly indicate their purpose
  • Validate inputs: Always check that required parameters are present and valid
  • Provide meaningful error messages: If Claude gets an error, it might try calling your function again with corrected parameters

Error handling is particularly important because Claude can use a failure to correct its next attempt. If you return a clear error message like "Location cannot be empty", Claude might retry the call with a valid location.
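
The three guidelines can be seen together in a small sketch of a date-addition tool. The name add_days_to_date, its parameters, and the YYYY-MM-DD input format are assumptions for illustration, not the final version of the duration tool.

```python
from datetime import date, timedelta


# Hypothetical tool: the names say what it does and what each argument means
def add_days_to_date(start_date, days):
    """Return start_date (assumed YYYY-MM-DD) shifted by a number of days."""
    # Validate that the required parameters are present and well formed
    if not start_date:
        raise ValueError("start_date cannot be empty")
    if not isinstance(days, int):
        raise ValueError(f"days must be an integer, got {days!r}")

    try:
        parsed_date = date.fromisoformat(start_date)
    except (TypeError, ValueError):
        # State the expected format so a retry can fix the argument
        raise ValueError(
            f"start_date must be in YYYY-MM-DD format, got {start_date!r}"
        ) from None

    return (parsed_date + timedelta(days=days)).isoformat()


print(add_days_to_date("2024-03-15", 20))  # 2024-04-04
```

Each message names the parameter at fault and what was wrong with it, which gives Claude something specific to correct.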

Building Your First Tool Function

Let's create a function to get the current date and time. This function will accept a format string to control how the date appears:

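```python
from datetime import datetime

def get_current_datetime(date_format="%Y-%m-%d %H:%M:%S"):
    """Return the current local date and time formatted with date_format."""
    # Reject an empty format string with a message Claude can act on
    if not date_format:
        raise ValueError("date_format cannot be empty")
    return datetime.now().strftime(date_format)
```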

The default format string "%Y-%m-%d %H:%M:%S" produces output like "2024-03-15 14:30:45". You can customize this by passing different format strings:

```python
# Get just the time
get_current_datetime("%H:%M")  # Returns e.g. "14:30"

# Get a different date format
get_current_datetime("%B %d, %Y")  # Returns e.g. "March 15, 2024"
```
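
Because the output depends on when you call the function, it can be easier to try format strings against a fixed moment. This sketch uses the timestamp from the sample output; the variable name sample_moment is just illustrative, and the month name assumes an English locale.

```python
from datetime import datetime

# Illustrative fixed moment, so the output is the same on every run
sample_moment = datetime(2024, 3, 15, 14, 30, 45)

# %Y year, %m month number, %d day, %H hour (24-hour), %M minute, %S second
print(sample_moment.strftime("%Y-%m-%d %H:%M:%S"))  # 2024-03-15 14:30:45

# Case matters: %m is the month and %M is the minute
print(sample_moment.strftime("%m vs %M"))  # 03 vs 30

# %B is the full month name (assumes an English locale)
print(sample_moment.strftime("%B %d, %Y"))  # March 15, 2024
```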

Input Validation

The validation check "if not date_format:" ensures we don't try to format a date with an empty string. Claude rarely makes this mistake, but when it does, a clear error message helps it understand what went wrong and how to fix it.
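
A quick sketch shows what the check buys you by comparing a bare strftime call with the validated function. Trying None alongside the empty string is an added test case, included because the same check catches both.

```python
from datetime import datetime


def get_current_datetime(date_format="%Y-%m-%d %H:%M:%S"):
    if not date_format:
        raise ValueError("date_format cannot be empty")
    return datetime.now().strftime(date_format)


# Without validation, an empty format silently yields an empty string
print(repr(datetime.now().strftime("")))  # ''

# With validation, both falsy values (None is an added case) raise a clear error
for bad_format in ("", None):
    try:
        get_current_datetime(bad_format)
    except ValueError as error:
        print(f"{bad_format!r}: {error}")
```

An empty result tells Claude nothing about what went wrong, while the error message points directly at the parameter to fix.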

When a tool call fails and your application sends the error message back as the tool's result, Claude sees the exact text. This feedback loop lets Claude adjust its approach and try again with corrected parameters.
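
One way to close that loop is to catch the exception and package its message as the tool result. This is a minimal sketch: the helper build_tool_result and the ID "toolu_example" are hypothetical, and the dictionary fields are assumed to follow the tool_result block shape of Anthropic's Messages API.

```python
from datetime import datetime


def get_current_datetime(date_format="%Y-%m-%d %H:%M:%S"):
    if not date_format:
        raise ValueError("date_format cannot be empty")
    return datetime.now().strftime(date_format)


def build_tool_result(tool_use_id, tool_function, arguments):
    """Hypothetical helper: run a tool and wrap its output or its error."""
    try:
        content = str(tool_function(**arguments))
        is_error = False
    except Exception as error:
        # Forward the error text so Claude can correct its arguments
        content = str(error)
        is_error = True

    # Assumed tool_result block shape
    return {
        "type": "tool_result",
        "tool_use_id": tool_use_id,
        "content": content,
        "is_error": is_error,
    }


# "toolu_example" is a placeholder ID
result = build_tool_result("toolu_example", get_current_datetime, {"date_format": ""})
print(result["content"])  # date_format cannot be empty
```

Catching a broad Exception is deliberate here: any tool failure becomes a message Claude can read instead of crashing the chat loop.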

Next Steps

This tool function is only the first step. Next, you'll create a JSON schema that describes the function to Claude, then integrate it into your chat system. The function itself is straightforward Python; the complexity lies in connecting it correctly to Claude's tool-calling system.
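
As a preview, a schema for get_current_datetime might look something like this sketch. The variable name and description text are illustrative, and the name, description, and input_schema fields are assumed to follow the tool definition format of Anthropic's Messages API.

```python
import json

# Illustrative schema; top-level fields assume the Messages API tool format
get_current_datetime_schema = {
    "name": "get_current_datetime",
    "description": "Returns the current date and time in the requested format.",
    "input_schema": {
        "type": "object",
        "properties": {
            "date_format": {
                "type": "string",
                "description": "A Python strftime format string, e.g. %H:%M",
                "default": "%Y-%m-%d %H:%M:%S",
            }
        },
        # Empty because the function has a default for date_format
        "required": [],
    },
}

print(json.dumps(get_current_datetime_schema, indent=2))
```

The property name matches the function's parameter name, so the arguments Claude sends can be passed straight to the function as keyword arguments.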