After writing your tool function, the next step is to create a JSON schema that tells Claude which arguments the function expects and how to use it. The schema acts as documentation that Claude reads to decide when and how to call your tool.

Understanding JSON Schema

JSON Schema isn't specific to AI or tool calling. It's a widely used specification for describing and validating JSON data, and it has been around for years. The AI community adopted it because it's a convenient way to describe function parameters and to check that a set of arguments has the expected shape.

[Figure: JSON schema for a get_weather tool. input_schema is an object with a required string property "location".]
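To see what validation means for the get_weather schema, here is a minimal sketch. The find_errors helper is hypothetical and covers only three rules (the input is an object, required properties are present, string properties are strings), so treat it as an illustration rather than a full JSON Schema validator.

```python
# input_schema for get_weather: an object with one required string property.
weather_input_schema = {
    "type": "object",
    "properties": {"location": {"type": "string"}},
    "required": ["location"],
}


def find_errors(schema, data):
    """Hypothetical helper: checks a small subset of JSON Schema rules."""
    if not isinstance(data, dict):
        return ["input must be an object"]

    # Every name listed in "required" must be present.
    errors = [
        f"missing required property: {key}"
        for key in schema.get("required", [])
        if key not in data
    ]

    # Properties declared as strings must hold string values.
    for key, rules in schema.get("properties", {}).items():
        if key in data and rules.get("type") == "string" and not isinstance(data[key], str):
            errors.append(f"{key} must be a string")
    return errors


print(find_errors(weather_input_schema, {"location": "Paris"}))  # []
print(find_errors(weather_input_schema, {}))  # ['missing required property: location']
print(find_errors(weather_input_schema, {"location": 42}))  # ['location must be a string']
```

For real projects, a dedicated JSON Schema validation library is a better fit than a hand-written check.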

The complete tool specification has three main parts:

  • name - The function name (like "get_weather")
  • description - What the tool does and when to use it
  • input_schema - The actual JSON schema describing the arguments
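Put together, the three parts might look like this minimal sketch for get_weather. The description text is an assumption written for illustration. Note that only input_schema is JSON Schema; name and description are plain strings that sit next to it.

```python
import json

get_weather_schema = {
    # The function name Claude uses to request the tool.
    "name": "get_weather",
    # Assumed wording, for illustration only.
    "description": "Gets the current weather for a location.",
    # The JSON Schema that describes the arguments.
    "input_schema": {
        "type": "object",
        "properties": {"location": {"type": "string"}},
        "required": ["location"],
    },
}

# The specification is plain data, so it serializes directly to JSON.
as_json = json.dumps(get_weather_schema, indent=2)
print(as_json)
```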

Writing Effective Descriptions

[Figure: Annotated get_weather tool schema with name, description, and an input_schema describing a required location string.]

Claude never sees your function's code, so the description field is its main source of information about what the tool does. Follow these best practices:

  • Explain what the tool does, when to use it, and what it returns
  • Aim for 3-4 sentences
  • Provide detailed descriptions for each argument as well

The input_schema section describes your function's parameters in standard JSON Schema format, giving each argument a type and its own description.
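As a rough sketch of these practices, compare a vague description with a detailed one for get_weather. The wording, and the behavior it describes (current conditions only, a text summary as the return value), are assumptions; your description should match what your function actually does.

```python
# Too vague: says nothing about when to use the tool or what it returns.
vague_description = "Gets weather."

# Assumed behavior, for illustration: covers what, when, returns, and limits.
detailed_description = (
    "Gets the current weather for a single location. "
    "Use it when the user asks about present conditions in a specific place. "
    "Returns a short text summary of the temperature and conditions. "
    "It does not provide forecasts or historical data."
)

get_weather_schema = {
    "name": "get_weather",
    "description": detailed_description,
    "input_schema": {
        "type": "object",
        "properties": {
            "location": {
                "type": "string",
                # Each argument gets its own description, ideally with an example.
                "description": "The city to look up, for example 'Paris, France'.",
            }
        },
        "required": ["location"],
    },
}
```

Stating what the tool does not do can be as useful as stating what it does, since it helps Claude avoid calling the tool for requests it can't satisfy.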

The Easy Way: Let Claude Write Your Schema

Instead of writing JSON schemas from scratch, you can use Claude itself to generate them. Here's the process:

  1. Copy your tool function
  2. Paste it into a chat with Claude and ask for a JSON schema for tool calling
  3. Include the Anthropic documentation on tool use as context
  4. Let Claude generate a properly formatted schema that follows those best practices

[Figure: Claude.ai new chat with the prompt and the get_current_datetime function in the message box, and a tool use documentation tab.]

The prompt should be something like: "Write a valid JSON schema spec for the purposes of tool calling for this function. Follow the best practices listed in the attached documentation."
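If you do this for several tools, you could assemble the message in code. This is a minimal sketch: the build_schema_prompt helper and the XML-style tags are assumptions, and the documentation text is a placeholder you would replace with the real content.

```python
INSTRUCTION = (
    "Write a valid JSON schema spec for the purposes of tool calling for this function. "
    "Follow the best practices listed in the attached documentation."
)


def build_schema_prompt(function_source, documentation):
    """Hypothetical helper: joins the instruction, the function, and the docs."""
    # The tag names are arbitrary; they only separate the sections.
    return (
        f"{INSTRUCTION}\n\n"
        f"<function>\n{function_source}\n</function>\n\n"
        f"<documentation>\n{documentation}\n</documentation>"
    )


# The tool function, stored as text.
function_source = (
    'def get_current_datetime(date_format="%Y-%m-%d %H:%M:%S"):\n'
    "    if not date_format:\n"
    '        raise ValueError("date_format cannot be empty")\n'
    "    return datetime.now().strftime(date_format)"
)

# Placeholder: paste the tool use documentation here.
prompt = build_schema_prompt(function_source, "(tool use documentation)")
print(prompt)
```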

Implementing the Schema in Code

Once Claude generates your schema, copy it into your code file. Use a consistent naming pattern like function_name_schema to keep things organized:

python
get_current_datetime_schema = {
    "name": "get_current_datetime",
    "description": "Returns the current date and time formatted according to the specified format",
    "input_schema": {
        "type": "object",
        "properties": {
            "date_format": {
                "type": "string",
                "description": "A string specifying the format of the returned datetime. Uses Python's strftime format codes.",
                "default": "%Y-%m-%d %H:%M:%S"
            }
        },
        "required": []
    }
}
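A generated schema is worth checking against the function it describes. In JSON Schema, default is only an annotation, so the value actually used when date_format is omitted comes from the Python signature. This minimal sketch compares the two; the schema_matches_function helper is an assumption.

```python
import inspect
from datetime import datetime


# The tool function.
def get_current_datetime(date_format="%Y-%m-%d %H:%M:%S"):
    if not date_format:
        raise ValueError("date_format cannot be empty")
    return datetime.now().strftime(date_format)


# The input_schema portion of the tool specification (descriptions omitted).
input_schema = {
    "type": "object",
    "properties": {
        "date_format": {"type": "string", "default": "%Y-%m-%d %H:%M:%S"}
    },
    "required": [],
}


def schema_matches_function(schema, func):
    """Hypothetical helper: compares names, required arguments, and defaults."""
    params = inspect.signature(func).parameters
    properties = schema["properties"]

    # The schema and the function must list the same argument names.
    if set(params) != set(properties):
        return False

    # Arguments without a Python default must be marked as required.
    no_default = {n for n, p in params.items() if p.default is inspect.Parameter.empty}
    if no_default != set(schema.get("required", [])):
        return False

    # Any default stated in the schema must equal the Python default.
    return all(
        rules["default"] == params[name].default
        for name, rules in properties.items()
        if "default" in rules
    )


print(schema_matches_function(input_schema, get_current_datetime))  # True
```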

Adding Type Safety

For better type checking, import and use the ToolParam type from the Anthropic library:

```python
from anthropic.types import ToolParam

get_current_datetime_schema = ToolParam({
    # your schema dictionary here
})
```

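This isn't required for the code to run: ToolParam is a TypedDict, so the result is still a plain dictionary at runtime. The benefit is static: your editor or type checker can flag mistakes in the schema, and it won't report type errors when you use the schema later in your code.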
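To see why the wrapper helps with type checking but not at runtime, here is a minimal sketch using only the standard library. ToolSpec is a hypothetical, simplified stand-in for ToolParam and does not reproduce its real fields.

```python
from typing import Any, TypedDict


class ToolSpec(TypedDict):
    """Hypothetical stand-in for ToolParam, simplified for illustration."""

    name: str
    description: str
    input_schema: dict[str, Any]


good_spec = ToolSpec({
    "name": "get_current_datetime",
    "description": "Returns the current date and time.",
    "input_schema": {"type": "object", "properties": {}},
})

# A type checker flags the misspelled key, but Python runs it without complaint.
bad_spec = ToolSpec({
    "nmae": "get_current_datetime",
    "description": "Returns the current date and time.",
    "input_schema": {"type": "object", "properties": {}},
})

print(type(good_spec) is dict)  # True
print("name" in bad_spec)  # False
```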

Together, a well-written tool function and a detailed JSON schema give Claude what it needs to understand your tools and use them correctly in conversations.