Once the core tool-handling infrastructure is in place, adding more tools to your Claude implementation is straightforward. This tutorial shows the pattern: pass each new tool's schema to Claude, then route its calls to the matching function.

The three tools we need, described below: get the current date and time, add a duration to a datetime, and set a reminder.

The Tools We're Adding

We need three main capabilities for our reminder system:

  • Get the current date and time - Claude needs a tool to find out the current date and time
  • Add a duration to a datetime - Claude can make mistakes in date arithmetic, so a tool does the calculation
  • Set a reminder - Claude needs a way to create the reminder itself

The good news is that most of the implementation work is already done. The add_duration_to_datetime function supports six time units (seconds, minutes, hours, days, weeks, months) and returns the result as a formatted datetime string.
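
A minimal sketch of how such a function could cover those units follows. The parameter names (datetime_str, duration, unit, input_format), their defaults, and the end-of-month rule are assumptions for illustration; the output format is modeled on the result string that appears in the notebook's messages list.

```python
import calendar
from datetime import datetime, timedelta


# Assumed signature: parameter names and defaults are hypothetical.
def add_duration_to_datetime(datetime_str, duration=0, unit="days", input_format="%Y-%m-%d"):
    start = datetime.strptime(datetime_str, input_format)

    if unit in ("seconds", "minutes", "hours", "days", "weeks"):
        # Fixed-length units map directly onto timedelta keyword arguments.
        result = start + timedelta(**{unit: duration})
    elif unit == "months":
        # Months vary in length, so shift the month and year by hand.
        year_offset, month_index = divmod(start.month - 1 + duration, 12)
        year, month = start.year + year_offset, month_index + 1
        # Assumed rule: clamp to the last valid day of the target month.
        day = min(start.day, calendar.monthrange(year, month)[1])
        result = start.replace(year=year, month=month, day=day)
    else:
        raise ValueError(f"Unsupported unit: {unit}")

    return result.strftime("%A, %B %d, %Y %I:%M:%S %p")


print(add_duration_to_datetime("2050-01-31", 1, "months"))
# Monday, February 28, 2050 12:00:00 AM
```

Months get their own branch because timedelta has no months argument.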

Notebook defining set_reminder, which prints the timestamp and content, then the start of add_duration_to_datetime_schema.

The set_reminder function is a placeholder: it prints the reminder's details instead of creating a real system reminder.
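
A placeholder like this could be as small as the sketch below. The parameter names content and timestamp are assumed from the notebook description, and returning the confirmation string is an addition of this sketch rather than something the notebook is known to do.

```python
# Assumed parameter names: content and timestamp.
def set_reminder(content, timestamp):
    message = f"Setting the following reminder for {timestamp}: {content}"
    # Placeholder behavior: print instead of scheduling anything.
    print(message)
    # Assumption: return the text so the tool result is not empty.
    return message


set_reminder("Doctor's appointment", "2050-06-27T00:00:00")
# Setting the following reminder for 2050-06-27T00:00:00: Doctor's appointment
```

Returning a value gives Claude something concrete to read in the tool result, since it never sees what the function prints.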

Adding Tools to the Conversation

The process follows the same pattern we established earlier. First, update the run_conversation function to include the new tool schemas:

```python
# Inside run_conversation: pass every tool schema on each request
response = chat(messages, tools=[
    get_current_datetime_schema,
    add_duration_to_datetime_schema,
    set_reminder_schema,
])
```

Notebook cell where run_tool handles only get_current_datetime and run_tools calls it for each "tool_use" block in a message.

The tools list tells Claude which tools it can call during the conversation.
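
Each entry in that list is a dictionary with a name, a description, and a JSON Schema under input_schema. The sketch below shows one plausible shape for set_reminder_schema; the description text, the property names, and the matches_signature helper are assumptions, not the notebook's exact definitions.

```python
import inspect

# Hypothetical wording and property names, for illustration only.
set_reminder_schema = {
    "name": "set_reminder",
    "description": "Creates a reminder with the given content at the given time.",
    "input_schema": {
        "type": "object",
        "properties": {
            "content": {"type": "string", "description": "Text of the reminder."},
            "timestamp": {"type": "string", "description": "ISO 8601 date and time."},
        },
        "required": ["content", "timestamp"],
    },
}


# Stand-in for the placeholder function, with assumed parameter names.
def set_reminder(content, timestamp):
    print(f"Setting the following reminder for {timestamp}: {content}")


# Hypothetical helper: compare schema properties with the function's parameters.
def matches_signature(schema, func):
    properties = set(schema["input_schema"]["properties"])
    parameters = set(inspect.signature(func).parameters)
    return properties == parameters


print(matches_signature(set_reminder_schema, set_reminder))  # True
```

The property names matter because run_tool unpacks Claude's input as keyword arguments, so a name the function does not accept raises a TypeError.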

Handling Tool Execution

Next, update the run_tool function to handle the new tool calls:

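```python
def run_tool(tool_name, tool_input):
    # Unpack Claude's input as keyword arguments for the matching function
    if tool_name == "get_current_datetime":
        return get_current_datetime(**tool_input)
    elif tool_name == "add_duration_to_datetime":
        return add_duration_to_datetime(**tool_input)
    elif tool_name == "set_reminder":
        return set_reminder(**tool_input)
```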

Notebook cell with the run_tool function shown above, then the start of run_tools, which collects tool_use blocks.

The pattern is consistent: check the tool name, call the corresponding function with the provided input, and return the result.
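
To see where that return value goes, here is a minimal sketch of run_tools calling run_tool for each tool_use block. It assumes content blocks are plain dictionaries rather than SDK objects, trims run_tool to a single stubbed tool, and uses made-up ids; the error handling is one reasonable choice, not necessarily the notebook's.

```python
import json


def run_tool(tool_name, tool_input):
    # Trimmed, hypothetical stub with a single known tool.
    if tool_name == "set_reminder":
        return f"Reminder set for {tool_input['timestamp']}"
    raise ValueError(f"Unknown tool: {tool_name}")


# Assumption: content_blocks is a list of plain dictionaries.
def run_tools(content_blocks):
    results = []
    for block in content_blocks:
        if block["type"] != "tool_use":
            continue  # Text blocks need no execution.
        try:
            content = json.dumps(run_tool(block["name"], block["input"]))
            is_error = False
        except Exception as exc:
            # Report the failure back to Claude instead of crashing the loop.
            content = f"Error: {exc}"
            is_error = True
        results.append({
            "type": "tool_result",
            "tool_use_id": block["id"],  # Links the result to its request.
            "content": content,
            "is_error": is_error,
        })
    return results


blocks = [
    {"type": "text", "text": "Setting the reminder now."},
    {"type": "tool_use", "id": "id_1", "name": "set_reminder",
     "input": {"content": "Doctor's appointment", "timestamp": "2050-06-27T00:00:00"}},
    {"type": "tool_use", "id": "id_2", "name": "missing_tool", "input": {}},
]
results = run_tools(blocks)
print([r["is_error"] for r in results])  # [False, True]
```

Nothing in run_tools mentions a specific tool, which is why it does not change when you add one.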

Testing Multiple Tool Usage

Let's test with a request that needs more than one tool: "Set a reminder for my doctor's appointment. It's 177 days after Jan 1st, 2050."

This request requires Claude to:

  1. Calculate the date 177 days after January 1st, 2050
  2. Set a reminder for that calculated date

Notebook output in which set_reminder prints "Setting the following reminder for 2050-06-27T00:00:00: Doctor's appointment".

Claude first explains what it needs to do, then calls add_duration_to_datetime to get June 27, 2050, and finally calls set_reminder with that date.
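
You can confirm the date independently with the standard library. This quick check assumes a midnight start time, and the format string is inferred from the notebook output.

```python
from datetime import datetime, timedelta

# Assumption: the appointment date is counted from midnight on January 1st.
appointment = datetime(2050, 1, 1) + timedelta(days=177)

# Inferred human-readable format, matching the tool result.
readable = appointment.strftime("%A, %B %d, %Y %I:%M:%S %p")
# ISO 8601 form, matching the timestamp that set_reminder prints.
iso = appointment.isoformat()

print(readable)  # Monday, June 27, 2050 12:00:00 AM
print(iso)       # 2050-06-27T00:00:00
```

By hand: January through May 2050 contain 31 + 28 + 31 + 30 + 31 = 151 days, which lands on June 1, and the remaining 26 days land on June 27.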

Understanding the Message Flow

The conversation history shows how Claude uses several tools, across several messages, to answer a single request. The first assistant message contains a text block explaining the plan and a tool use block for the date calculation.

Messages list with the add_duration_to_datetime call, its result "Monday, June 27, 2050 12:00:00 AM", then set_reminder.

After receiving the tool result, Claude sends another message with a text block and a second tool use block that sets the reminder. This is how Claude chains tool calls: the result of one call becomes the input to the next.
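
A simplified sketch of that history is below. The ids, the assistant's wording, the input field names, and the outline helper are all hypothetical; only the order of the blocks and the date result come from the notebook.

```python
# Hypothetical ids, text, and input field names; blocks shown as plain dictionaries.
messages = [
    {"role": "user", "content": [
        {"type": "text", "text": "Set a reminder 177 days after Jan 1st, 2050."},
    ]},
    {"role": "assistant", "content": [
        {"type": "text", "text": "First I will calculate the date."},
        {"type": "tool_use", "id": "id_1", "name": "add_duration_to_datetime",
         "input": {"datetime_str": "2050-01-01", "duration": 177, "unit": "days"}},
    ]},
    # Tool results travel back in a user message and cite the request id.
    {"role": "user", "content": [
        {"type": "tool_result", "tool_use_id": "id_1",
         "content": "Monday, June 27, 2050 12:00:00 AM"},
    ]},
    {"role": "assistant", "content": [
        {"type": "text", "text": "Now I will set the reminder."},
        {"type": "tool_use", "id": "id_2", "name": "set_reminder",
         "input": {"content": "Doctor's appointment", "timestamp": "2050-06-27T00:00:00"}},
    ]},
]


# Hypothetical helper: summarize each message as its role and block types.
def outline(history):
    return [
        f"{m['role']}: {', '.join(block['type'] for block in m['content'])}"
        for m in history
    ]


for line in outline(messages):
    print(line)
# user: text
# assistant: text, tool_use
# user: tool_result
# assistant: text, tool_use
```

The two calls arrive in separate messages here because set_reminder needs a timestamp that only exists once the first result comes back.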

Key Takeaways

Once you have the basic tool infrastructure set up, adding new tools follows a simple three-step process:

  1. Implement the tool function and write its schema
  2. Add the schema to the tools list in run_conversation
  3. Add a case for the new tool in the run_tool function
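
The steps above can be sketched with a hypothetical extra tool, get_day_of_week, which is not part of the reminder system. Its name, its date_str parameter, and its schema are assumptions, and the existing tools are left out to keep the example short.

```python
from datetime import date


# Implement the function (hypothetical tool and parameter name).
def get_day_of_week(date_str):
    return date.fromisoformat(date_str).strftime("%A")


# Describe it to Claude (hypothetical schema).
get_day_of_week_schema = {
    "name": "get_day_of_week",
    "description": "Returns the weekday name for a date.",
    "input_schema": {
        "type": "object",
        "properties": {
            "date_str": {"type": "string", "description": "Date as YYYY-MM-DD."},
        },
        "required": ["date_str"],
    },
}

# Add the schema to the tools list; the existing schemas are omitted here.
tools = [get_day_of_week_schema]


# Add a case to run_tool; the existing cases are omitted here.
def run_tool(tool_name, tool_input):
    if tool_name == "get_day_of_week":
        return get_day_of_week(**tool_input)
    raise ValueError(f"Unknown tool: {tool_name}")


print(run_tool("get_day_of_week", {"date_str": "2050-06-27"}))  # Monday
```

The name in the schema and the string compared in run_tool must be identical, or the call never reaches the function.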

The code you already have (run_conversation and run_tools) handles message passing, tool result formatting, and conversation flow for every tool, so none of that logic needs rewriting. That lets you build assistants that perform several related tasks in sequence.
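
A minimal sketch of a loop that drives this flow, assuming responses are plain dictionaries with a stop_reason field, is below. The scripted replies, the stubbed chat and run_tool functions, and the ids are hypothetical stand-ins so the example runs without an API key.

```python
# Hypothetical scripted replies standing in for real API responses.
replies = iter([
    {"stop_reason": "tool_use", "content": [
        {"type": "tool_use", "id": "id_1", "name": "add_duration_to_datetime", "input": {}}]},
    {"stop_reason": "tool_use", "content": [
        {"type": "tool_use", "id": "id_2", "name": "set_reminder", "input": {}}]},
    {"stop_reason": "end_turn", "content": [
        {"type": "text", "text": "Your reminder is set."}]},
])


def chat(messages, tools):
    # Stub: ignore the arguments and return the next scripted reply.
    return next(replies)


def run_tool(tool_name, tool_input):
    # Stub: report which tool was requested.
    return f"ran {tool_name}"


def run_conversation(messages):
    while True:
        response = chat(messages, tools=[])  # Schemas omitted in this sketch.
        messages.append({"role": "assistant", "content": response["content"]})
        # Stop once Claude no longer asks for a tool.
        if response["stop_reason"] != "tool_use":
            return messages
        # Run every requested tool and send the results back as a user message.
        results = [
            {"type": "tool_result", "tool_use_id": block["id"],
             "content": run_tool(block["name"], block["input"])}
            for block in response["content"]
            if block["type"] == "tool_use"
        ]
        messages.append({"role": "user", "content": results})


history = run_conversation([{"role": "user", "content": "Set my reminder."}])
print([m["role"] for m in history])
# ['user', 'assistant', 'user', 'assistant', 'user', 'assistant']
```

The loop keeps going for as long as Claude requests tools, so a chain of two calls and a chain of ten need the same code.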