When building AI-powered applications, you'll need to choose between two main architectural patterns: workflows and agents. Each has distinct advantages and trade-offs that make it suitable for different scenarios.

Figure: side-by-side comparison of workflows and agents, with a summary, benefits, and downsides for each, described below.

Workflows

A workflow is a predefined series of calls to Claude designed to solve a known problem or set of problems. Think of it as a recipe: you know exactly what ingredients you need and what steps to follow.

Use a workflow when you can picture the flow of steps ahead of time. The key idea is to break a big task into much smaller, more specific subtasks.
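Here is a minimal sketch of that idea, assuming a made-up support ticket task split into three subtasks. The function names, prompts, and canned replies are hypothetical, and fake_model stands in for a real call to Claude so the example runs offline.

```python
from typing import Callable

# Assumption: a "model" is any function that takes a prompt and returns text.
CallModel = Callable[[str], str]


def ticket_workflow(ticket: str, call_model: CallModel) -> str:
    """Hypothetical workflow: our code fixes the steps and their order."""
    # Step 1: reduce the raw ticket to a single problem statement.
    problem = call_model(f"State the customer's problem in one sentence:\n{ticket}")
    # Step 2: classify using only the output of step 1.
    category = call_model(f"Classify as billing, bug, or other:\n{problem}")
    # Step 3: draft a reply using the outputs of steps 1 and 2.
    return call_model(f"Draft a reply for a {category} issue:\n{problem}")


def fake_model(prompt: str) -> str:
    """Hypothetical stand-in for Claude that returns canned text."""
    if prompt.startswith("State"):
        return "The customer was charged twice."
    if prompt.startswith("Classify"):
        return "billing"
    return "Sorry about the duplicate charge. We are looking into it."


reply = ticket_workflow("Why do I see two charges on my card?", fake_model)
print(reply)
```

Notice that the model never decides what happens next. It fills in each step, while the code owns the sequence.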

Benefits of Workflows

  • Claude can focus on one subtask at a time, generally leading to higher accuracy
  • Far easier to evaluate and test, since you know each exact step
  • More predictable and reliable execution
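Because each step is known in advance, you can score one step on its own. The sketch below assumes a hypothetical classification step and a few invented test cases; fake_model is a deliberately crude stand-in for Claude, so the score says nothing about real model accuracy.

```python
from typing import Callable


def classify(problem: str, call_model: Callable[[str], str]) -> str:
    """Hypothetical single workflow step."""
    answer = call_model(f"Classify as billing, bug, or other:\n{problem}")
    return answer.strip().lower()  # Normalize before comparing to a label.


def step_accuracy(
    cases: list[tuple[str, str]], call_model: Callable[[str], str]
) -> float:
    """Fraction of (input, expected label) pairs the step gets right."""
    correct = sum(classify(text, call_model) == label for text, label in cases)
    return correct / len(cases)


def fake_model(prompt: str) -> str:
    """Hypothetical stand-in for Claude that never answers 'other'."""
    return "billing" if "charged" in prompt else "bug"


# Invented test cases, for illustration only.
cases = [
    ("I was charged twice", "billing"),
    ("The app crashes on login", "bug"),
    ("How do I update my name?", "other"),
]
accuracy = step_accuracy(cases, fake_model)
print(f"{accuracy:.2f}")  # prints 0.67
```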

Downsides of Workflows

  • Far less flexible, since each workflow is dedicated to solving a specific type of task
  • Generally a more constrained user experience, since you need to know the exact inputs to the flow up front
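One way this constraint tends to show up in code is as a fixed set of required inputs. The field names and prompt below are hypothetical; the sketch only shows that the flow cannot start until every expected input is present.

```python
# Hypothetical inputs that this particular workflow was designed around.
REQUIRED_FIELDS = ("product", "audience", "tone")


def build_first_prompt(inputs: dict[str, str]) -> str:
    """Validate the inputs, then build the prompt for the first step."""
    missing = [field for field in REQUIRED_FIELDS if not inputs.get(field)]
    if missing:
        # The workflow has no step for gathering missing details, so it stops.
        raise ValueError(f"Missing inputs: {', '.join(missing)}")
    return (
        f"Write a {inputs['tone']} description of {inputs['product']} "
        f"for {inputs['audience']}."
    )


try:
    build_first_prompt({"product": "a desk lamp"})
except ValueError as error:
    print(error)  # prints Missing inputs: audience, tone
```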

Agents

With an agent, you give Claude a set of basic tools and expect it to formulate a plan for using those tools to complete a task. Instead of following a predetermined path, Claude works out for itself which steps to take as challenges come up.
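A minimal sketch of this pattern is a loop in which the model picks the next action. The tools, the action dictionary format, and the step limit are simplified assumptions rather than Claude's actual tool use format, and fake_model is a scripted stand-in so the example runs offline.

```python
from typing import Any, Callable

# Hypothetical basic tools the agent can combine.
TOOLS: dict[str, Callable[..., Any]] = {
    "add": lambda a, b: a + b,
    "multiply": lambda a, b: a * b,
}


def run_agent(
    task: str, choose_action: Callable[[list[dict]], dict], max_steps: int = 10
) -> Any:
    """Let the model choose each step until it gives a final answer."""
    history: list[dict] = [{"task": task}]
    for _ in range(max_steps):
        # Assumed format: {"tool": name, "args": {...}} or {"answer": value}.
        action = choose_action(history)
        if "answer" in action:
            return action["answer"]
        result = TOOLS[action["tool"]](**action["args"])
        # Feed the result back so it can inform the next decision.
        history.append({"tool": action["tool"], "result": result})
    raise RuntimeError("Agent did not finish within max_steps")


def fake_model(history: list[dict]) -> dict:
    """Hypothetical stand-in for Claude with a scripted plan."""
    results = [entry["result"] for entry in history if "result" in entry]
    if not results:
        return {"tool": "add", "args": {"a": 2, "b": 3}}
    if len(results) == 1:
        return {"tool": "multiply", "args": {"a": results[0], "b": 4}}
    return {"answer": results[-1]}


answer = run_agent("What is (2 + 3) * 4?", fake_model)
print(answer)  # prints 20
```

The loop itself contains no plan. It runs whichever tool the model requests, and the step limit keeps a stuck agent from looping forever.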

Benefits of Agents

  • Allow for a more flexible user experience
  • Far more flexible task completion, since Claude can combine tools in unexpected ways to handle a wide variety of tasks
  • Can create their own inputs from user queries and ask the user for more information when needed
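One possible way to let an agent ask for more input is to treat a question to the user as just another action. In this sketch the action format, the function names, and the scripted fake_model are all hypothetical.

```python
from typing import Callable


def run_agent(
    request: str,
    choose_action: Callable[[list[str]], dict],
    ask_user: Callable[[str], str],
    max_steps: int = 5,
) -> str:
    """Loop until the model answers, relaying its questions to the user."""
    messages = [request]
    for _ in range(max_steps):
        # Assumed format: {"ask": question} or {"answer": text}.
        action = choose_action(messages)
        if "answer" in action:
            return action["answer"]
        # Add the user's reply so the model sees it on the next turn.
        messages.append(ask_user(action["ask"]))
    raise RuntimeError("Agent did not finish within max_steps")


def fake_model(messages: list[str]) -> dict:
    """Hypothetical stand-in for Claude that asks one clarifying question."""
    if len(messages) == 1:
        return {"ask": "Which city are you visiting?"}
    return {"answer": f"Here is a plan for {messages[-1]}."}


# A canned reply replaces real user input; the built-in input would also fit here.
plan = run_agent("Plan my weekend trip", fake_model, lambda question: "Lisbon")
print(plan)  # prints Here is a plan for Lisbon.
```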

Downsides of Agents

  • Lower task completion rate than workflows
  • More challenging to instrument, test, and evaluate, since you often don't know which series of steps the agent will execute
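To see why testing is harder, consider two runs that reach the same correct answer by different routes. One option, sketched here with hypothetical tools and two scripted runs standing in for Claude, is to grade the final outcome and record the tool calls for debugging rather than assert on a fixed sequence.

```python
from typing import Any, Callable

# Hypothetical tools available to the agent.
BASE_TOOLS: dict[str, Callable[..., Any]] = {
    "add": lambda a, b: a + b,
    "multiply": lambda a, b: a * b,
}


def traced(name: str, tool: Callable[..., Any], trace: list[str]) -> Callable[..., Any]:
    """Wrap a tool so its name is logged each time it is called."""
    def wrapper(*args: Any) -> Any:
        trace.append(name)
        return tool(*args)
    return wrapper


def evaluate(run: Callable[[dict], Any], expected: Any) -> tuple[bool, list[str]]:
    """Grade the final answer and return the path taken to reach it."""
    trace: list[str] = []
    tools = {name: traced(name, tool, trace) for name, tool in BASE_TOOLS.items()}
    passed = run(tools) == expected
    return passed, trace


# Two scripted, equally valid ways to compute (2 + 3) * 4.
def run_one(tools: dict) -> int:
    return tools["multiply"](tools["add"](2, 3), 4)


def run_two(tools: dict) -> int:
    return tools["add"](tools["multiply"](2, 4), tools["multiply"](3, 4))


first = evaluate(run_one, 20)
second = evaluate(run_two, 20)
print(first)   # prints (True, ['add', 'multiply'])
print(second)  # prints (True, ['multiply', 'multiply', 'add'])
```

A test that required one exact sequence of calls would fail one of these runs even though both answers are correct.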

Choosing the Right Approach

While agents are interesting from a technical perspective, remember that your primary goal as an engineer is to solve problems reliably. Users probably don't care that you've built a fancy agent; they want a product that works 100% of the time.

The general recommendation is to implement workflows wherever possible and resort to agents only when they are truly required. Workflows give you the predictability and reliability that most production applications need, while agents provide flexibility for scenarios where the exact solution path can't be predetermined.
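One way to apply this advice inside a single application is sketched below: known request types go to a workflow, and only the rest fall back to an agent. The request types, handlers, and keyword-based classifier are hypothetical placeholders; in practice the classifier could itself be a call to Claude.

```python
from typing import Callable

# Hypothetical workflows, each dedicated to one known type of task.
WORKFLOWS: dict[str, Callable[[str], str]] = {
    "refund": lambda request: "handled by refund workflow",
    "password": lambda request: "handled by password workflow",
}


def run_agent(request: str) -> str:
    """Hypothetical placeholder for an agent loop."""
    return "handled by agent"


def classify(request: str) -> str:
    """Placeholder classifier: return the first matching keyword, else 'unknown'."""
    text = request.lower()
    return next((name for name in WORKFLOWS if name in text), "unknown")


def handle(request: str) -> str:
    # Prefer a workflow, and use the agent only when no workflow matches.
    handler = WORKFLOWS.get(classify(request), run_agent)
    return handler(request)


print(handle("I need a refund"))           # prints handled by refund workflow
print(handle("Help me migrate my data"))   # prints handled by agent
```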